---
name: build-guide
description: >
  Help a clinic supervisor author a practice-area guide that configures how
  student-facing skills behave — intake questions, pedagogy posture (assist /
  guide / teach), review gates, cross-plugin checks, and local rules. Use when
  a supervising attorney wants to build or revise a per-practice-area guide,
  tune how the clinic skills behave for their clinic type, or set their
  teaching philosophy as plugin configuration.
argument-hint: "[optional: practice area — e.g., 'immigration', 'housing']"
---

# /build-guide

1. Load `~/.claude/plugins/config/claude-for-legal/legal-clinic/CLAUDE.md` → role (must be Supervising attorney), practice areas, jurisdiction.
2. If the user is not the supervising attorney, stop and redirect (students run `/legal-clinic:ramp`).
3. Otherwise, follow the workflow below.
4. Walk through: practice area → intake questions → pedagogy posture → review gates → cross-plugin checks → local rules.
5. Write `~/.claude/plugins/config/claude-for-legal/legal-clinic/guides/<practice-area>.md`. Create the `guides/` directory if needed.
6. Offer a test run of `/legal-clinic:draft` under the configured posture so the supervisor sees what a student sees.

```
/legal-clinic:build-guide
```

Multiple guides are fine — one per practice area. Re-run this command to revise. Edit the guide file directly for quick changes.

---

# Build Guide: Supervisor-Authored Practice-Area Guide

## Purpose

The supervisor guide is the dial that turns student-facing skills from "get the work done" to "teach the student to do the work." Every student-facing skill in this plugin reads the guide before producing output:

- Intake asks the questions the supervisor wants asked.
- Drafting skills apply the configured pedagogy posture (assist / guide / teach).
- Review gates route the items the supervisor cares about to the supervisor.
- Cross-plugin checks wrap skills from other plugins in a supervision layer.

This skill helps a supervisor author that guide in 5-10 minutes per practice area. The guide is plain markdown at a well-known path — edit it by hand anytime.

**Audience: the supervising attorney.** Not students. Students run `/legal-clinic:ramp` and then the student-facing skills; they don't author guides.

## Work-product header

Every output from this skill is a supervisor-facing configuration artifact, not student work product. Do NOT prepend `[AI-ASSISTED DRAFT — requires student analysis and attorney review]` to the output of this skill — that label is for student outputs. The guide file this skill writes is a supervisor configuration document; it sits next to CLAUDE.md in the plugin config directory, not in a matter workspace.

## Key things your guide should address

Offer this as a checklist the supervisor can skip through or use as the table of contents for the interview:

- What does a student need to know before they touch a case? (Ethics rules, confidentiality, their scope of authority)
- What are the 3-5 most common mistakes students make in this practice area, and how should the skill catch them?
- When must the student stop and get your sign-off? (Filing, sending to a client, making a representation, advising on strategy)
- What's the reading level for client communications? (6th grade is the usual target for legal aid)
- What local rules, forms, or deadlines should every student know?
- When should the skill teach vs. do? (Per document type — you can set a default and override per type)

Walk through the checklist at the start of the interview so the supervisor knows what's coming and can flag which items they already have strong views on versus which they want to think through. Skip any item the supervisor waves off; note it in the guide as "not specified — skill uses defaults."

## Workflow

### Step 1: Check role

This is a supervisor skill. Read `~/.claude/plugins/config/claude-for-legal/legal-clinic/CLAUDE.md` → `## Who's using this` → Role. If the role is not "Supervising attorney," say:

> This skill is for supervisors — it configures how the student-facing skills behave. If you're the supervisor, make sure your practice profile role is set to "Supervising attorney" in `/legal-clinic:cold-start-interview`. If you're a student, this isn't the right skill for you — run `/legal-clinic:ramp` to onboard, or ask your supervisor to author a guide for your clinic.

Then stop. Do not continue to Step 2 unless the role is "Supervising attorney."
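
The role check can be sketched as a lookup of one field inside one section of the profile. This is a minimal sketch, assuming the field is written as `Role: value` or `**Role:** value` on its own line; that layout and the helpers `read_field` and `is_supervisor` are hypothetical.

```python
from typing import Optional


def read_field(markdown: str, heading: str, field: str) -> Optional[str]:
    """Hypothetical helper: return `field` from the `## heading` section, or None."""
    in_section = False
    for line in markdown.splitlines():
        if line.startswith("## "):
            # Each H2 either opens the target section or closes it.
            in_section = line[3:].strip() == heading
            continue
        if in_section:
            # Assumption: "Role: value", optionally bolded or bulleted.
            plain = line.replace("*", "").strip(" -")
            key, sep, value = plain.partition(":")
            if sep and key.strip() == field:
                return value.strip()
    return None


def is_supervisor(profile: str) -> bool:
    """Hypothetical helper: True only for an explicit supervisor role."""
    return read_field(profile, "Who's using this", "Role") == "Supervising attorney"
```

A missing section or field returns `None`, so the check fails closed and the user gets the redirect.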

### Step 2: Which practice area?

> What clinic is this guide for? (Immigration / Housing / Family / Transactional / Criminal defense / Consumer / Other)

If the answer is "Other," ask for a short name. The practice-area name, lowercased and hyphenated, becomes the filename (`immigration-removal-defense.md`, `transactional-nonprofit.md`, etc.).

Check the practice areas listed in `CLAUDE.md` → `## Clinic profile` → Practice areas. If the chosen practice area is not listed there, note it: "I'll write this guide, but your practice profile doesn't list [area] as one of your clinic's practice areas. That's fine — you can add it later with `/legal-clinic:cold-start-interview --redo` — but the student-facing skills won't route intakes to this area until the profile lists it."

If a guide already exists at `~/.claude/plugins/config/claude-for-legal/legal-clinic/guides/<practice-area>.md`, offer: "A guide for [area] already exists at [path]. Do you want to (a) revise it section-by-section, (b) start fresh and overwrite, or (c) see what's there first?"
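
This step comes down to three facts: where the guide goes, whether the profile lists the area, and whether a guide already exists. A minimal sketch, assuming the practice areas have already been read from `CLAUDE.md` into a list and that any run of non-alphanumeric characters collapses to one hyphen; `slugify` and `preflight` are hypothetical names.

```python
import re
from pathlib import Path

GUIDES_DIR = Path("~/.claude/plugins/config/claude-for-legal/legal-clinic/guides")


def slugify(area: str) -> str:
    """Hypothetical helper: lowercase, hyphenated filename stem."""
    # Assumption: runs of anything other than a-z or 0-9 become one hyphen.
    return re.sub(r"[^a-z0-9]+", "-", area.lower()).strip("-")


def preflight(area: str, profile_areas: list, guides_dir: Path = GUIDES_DIR) -> dict:
    """Hypothetical helper: collect the facts that decide which prompts to show."""
    slug = slugify(area)
    if not slug:
        raise ValueError("ask the supervisor for a usable short name")
    path = guides_dir.expanduser() / f"{slug}.md"
    return {
        "path": path,
        # False: warn that intakes won't route here until the profile lists it.
        "listed": slug in {slugify(a) for a in profile_areas},
        # True: offer to revise, overwrite, or view the existing guide.
        "exists": path.exists(),
    }
```

Comparing slugs rather than raw names lets "Criminal defense" and "criminal-defense" count as the same area.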

### Step 3: Intake questions

> What should students ask a new client for this clinic type? I'll start with a generic intake for [practice area] — tell me what to add, remove, or change. What red flags should students look for? What makes a case a good fit for your clinic vs. a referral out?

Show the generic intake defaults for the practice area, using the same defaults that `client-intake` uses:

- **Immigration:** status, entry, prior applications, country conditions, family, criminal history, timeline urgency
- **Housing:** housing type, what happened, lease, habitability, timeline
- **Family:** relationship, issue, children, safety, orders, hearings
- **Consumer:** debt type, contacts, documentation, filings, deadlines

For practice areas outside those four, ask the supervisor to describe the intake from scratch.

Capture: questions to add, questions to remove, questions to rephrase, red flags (a list), good-fit criteria (cases the clinic takes), and refer-out criteria (cases the clinic sends elsewhere).
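
The add / remove / rephrase answers act as edits against the generic defaults. A minimal sketch using the Housing defaults, assuming added questions go at the end of the list; `merge_questions` and the sample edits are hypothetical.

```python
HOUSING_DEFAULTS = ["housing type", "what happened", "lease", "habitability", "timeline"]


def merge_questions(defaults, add=(), remove=(), rephrase=None):
    """Hypothetical helper: apply the supervisor's edits to the default questions."""
    rephrase = rephrase or {}
    # Editing a question that isn't a default is likely a typo, so ask again.
    unknown = (set(remove) | set(rephrase)) - set(defaults)
    if unknown:
        raise ValueError(f"not in the defaults: {sorted(unknown)}")
    # Drop removed questions and swap in rephrasings, keeping the default order.
    kept = [rephrase.get(q, q) for q in defaults if q not in remove]
    # Assumption: additions are appended, skipping any already present.
    return kept + [q for q in add if q not in kept]


# Hypothetical supervisor answers.
questions = merge_questions(
    HOUSING_DEFAULTS,
    add=["rent subsidy"],
    rephrase={"timeline": "notice and hearing dates"},
)
```

For a practice area with no defaults, pass an empty list and put the whole intake in `add`.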

### Step 4: Pedagogy posture

> How much should the skills do vs. how much should the student do?
>
> - **Guide (default):** The skill produces structure; students fill in substance; the skill gives feedback. Balanced — most clinics start here.
> - **Assist:** The skill produces work product; students review and learn by editing. Fastest, least pedagogical. Good for high-volume clinics or when deadlines are tight.
> - **Teach:** The skill doesn't produce work product — students draft, the skill gives Socratic feedback and only shows models after two attempts. Slowest, most pedagogical. Good for seminar-style clinics or when learning is the primary goal.
>
> You can set this per document type (e.g., teach for client letters, assist for file memos).

Capture the default posture for the practice area and any per-document overrides. The skills read these settings:

- `pedagogy_posture_default: assist | guide | teach`
- `pedagogy_posture_client_letter: [override]`
- `pedagogy_posture_memo: [override]`
- `pedagogy_posture_draft: [override]`

If the supervisor names a document type the skills don't currently have, record the intended posture in a `pedagogy_posture_other:` block with a note — future skills can read it.
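
One way a skill could resolve its posture is override first, then the practice-area default, then `guide`. A minimal sketch, assuming each setting appears on one line as `key: value` and that invalid values are ignored; `resolve_posture` is a hypothetical name, not how the student-facing skills are confirmed to parse the guide.

```python
import re

POSTURES = {"assist", "guide", "teach"}
# Assumption: key and value share a line, e.g. `pedagogy_posture_memo: assist`.
SETTING = re.compile(r"pedagogy_posture_(\w+):[ \t]*(\w+)")


def resolve_posture(guide: str, doc_type: str) -> str:
    """Hypothetical helper: override, then default, then the built-in "guide"."""
    # Keep only recognized postures; bracketed placeholders never match.
    settings = {k: v for k, v in SETTING.findall(guide) if v in POSTURES}
    return settings.get(doc_type, settings.get("default", "guide"))


# Hypothetical guide excerpt: teach for client letters, assist for memos.
excerpt = """\
`pedagogy_posture_default: guide`
- `pedagogy_posture_client_letter: teach`
- `pedagogy_posture_memo: assist`
"""
```

With this excerpt, `client_letter` resolves to `teach`, `memo` to `assist`, and `draft`, which has no override, falls back to `guide`.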

### Step 5: Review gates

> Which work product needs your review before it goes to a client? Which can students send directly? Default: everything client-facing needs review.

Present the options as a table the supervisor fills in:

| Work product | Gate |
|---|---|
| Intake summary | [student writes; supervisor reviews at case rounds / supervisor reviews before client sees / student keeps] |
| Memo (internal) | [supervisor reviews / student keeps] |
| Client letter (appointment / doc request / brief status) | [supervisor reviews / student sends directly] |
| Client letter (substantive advice / bad news) | [always supervisor — cannot override] |
| Draft filing (court / agency) | [always supervisor — cannot override] |
| Status update to court | [always supervisor — cannot override] |
| Research-start roadmap | [student works from it directly] |

Some gates are non-negotiable: substantive client letters (advice or bad news), court or agency filings, and status updates to a court always route through the supervisor under the clinic's supervision structure. Flag those as fixed; only the routine gates are configurable.
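
The precedence between fixed and configurable gates can be sketched as a short lookup. The work-product keys, the gate strings, and `resolve_gate` are hypothetical, and deferring unconfigured internal items to the cold-start supervision model is an assumption.

```python
# Hypothetical keys for rows of the review-gate table.
FIXED = {"client_letter_substantive", "draft_filing", "court_status"}
CLIENT_FACING = {"client_letter_routine"}


def resolve_gate(work_product: str, configured: dict) -> str:
    """Hypothetical helper: decide who must see a work product before it moves."""
    # Fixed gates are checked first, so the guide cannot override them.
    if work_product in FIXED:
        return "supervisor"
    if work_product in configured:
        return configured[work_product]
    # Default: everything client-facing needs review.
    if work_product in CLIENT_FACING:
        return "supervisor"
    # Assumption: other unconfigured items follow the cold-start model.
    return "cold-start default"
```

Because the fixed check runs before the configured lookup, a hand-edited guide that marks a filing as "student sends directly" still resolves to the supervisor.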

### Step 6: Cross-plugin checks

> Do you want students to use skills from other plugins (defined-terms checks, doc consistency, section references, research verification)? I can wrap them in supervision — the student runs the check, the output flags uncertainty for your review, nothing goes out without your sign-off.

Offer concrete examples tied to practice area:

- **Transactional clinic:** `commercial-legal:review` (NDA triage, vendor review) wrapped so the student runs the review, the output is flagged for supervisor review before going to the client.
- **Immigration clinic:** `litigation-legal:chronology` for building a timeline from client documents, flagged for supervisor review before it feeds a filing.
- **Housing clinic:** `litigation-legal:subpoena-triage` when the client brings in a subpoena, wrapped so the student drafts the response plan but the supervisor signs off.
- **Any clinic:** `privacy-legal:triage` if the student is handling any matter where personal data is shared outside the clinic.

If the supervisor names a cross-plugin skill they want, record: skill name, when students should use it, what supervision wrapper applies (always reviewer, only when flagged, never without supervisor).
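
Each recorded check is three fields. A minimal sketch; `Wrapper` and `CrossPluginCheck` are hypothetical.

```python
from dataclasses import dataclass
from enum import Enum


class Wrapper(Enum):
    """The three supervision wrappers."""
    ALWAYS = "always reviewer"
    WHEN_FLAGGED = "only when flagged"
    WITH_SUPERVISOR = "never without supervisor"


@dataclass(frozen=True)
class CrossPluginCheck:
    """Hypothetical record for one cross-plugin skill."""
    skill: str
    when: str
    wrapper: Wrapper

    def table_row(self) -> str:
        # One row for the guide's "Cross-plugin checks" table.
        return f"| {self.skill} | {self.when} | {self.wrapper.value} |"


chronology = CrossPluginCheck(
    "litigation-legal:chronology", "timeline from client documents", Wrapper.ALWAYS
)
```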

### Step 7: Local rules and jurisdiction

> What court(s) does your clinic practice in? Any local rules or forms students need to use?

Check `CLAUDE.md` → `## Jurisdiction` — the state and primary court are already set at cold-start. This step is for practice-area-specific local rules and forms (e.g., "Housing Court standing order on summary process answers," "USCIS filing address for the local field office," "Family Court self-help center forms and where to find them"). Offer to capture a short list of pointers the student-facing skills should use when drafting or advising.

### Step 8: Write the guide

Write to `~/.claude/plugins/config/claude-for-legal/legal-clinic/guides/<practice-area>.md`. Create the `guides/` directory if it doesn't exist. Use this structure:

```markdown
# Practice-area guide: [Practice area]

*Authored by the supervising attorney via `/legal-clinic:build-guide`. Student-facing skills read this before producing output. Edit directly anytime.*

**Last updated:** [date]
**Authored by:** [supervising attorney name from CLAUDE.md]

---

## Intake

**Questions to ask** (supplement/replace the generic defaults):
- [question 1]
- [question 2]
- ...

**Red flags** (surface these in the intake summary if present):
- [flag 1]
- [flag 2]

**Good-fit criteria** (cases this clinic takes):
- [criterion 1]
- [criterion 2]

**Refer-out criteria** (cases this clinic does not take):
- [criterion 1]
- [criterion 2]

---

## Pedagogy posture

`pedagogy_posture_default: [assist | guide | teach]`

Per-document overrides (optional):
- `pedagogy_posture_client_letter: [assist | guide | teach]`
- `pedagogy_posture_memo: [assist | guide | teach]`
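- `pedagogy_posture_draft: [assist | guide | teach]`
- `pedagogy_posture_other:` [document type, intended posture, and note; include only for a document type the skills don't have yet]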

**Rationale:** [one or two sentences from the supervisor on why this posture — helps next semester's supervising attorney understand the choice]

---

## Review gates

| Work product | Gate |
|---|---|
| Intake summary | [gate] |
| Memo (internal) | [gate] |
| Client letter — routine | [gate] |
| Client letter — substantive | supervisor (fixed) |
| Draft filing | supervisor (fixed) |
| Court-facing status | supervisor (fixed) |
| Research roadmap | [gate] |

---

## Cross-plugin checks

| Skill | When students use it | Supervision wrapper |
|---|---|---|
| [plugin:skill] | [situation] | [wrapper] |

---

## Local rules and jurisdiction

**Court(s):** [from CLAUDE.md or additional courts for this practice area]
**Practice-area-specific local rules and forms:**
- [pointer 1]
- [pointer 2]
```

Fill every section from the supervisor's answers; do not invent content. Record any checklist item the supervisor waved off as not specified, and leave a section empty only if the supervisor asked for that.

Then tell the supervisor:

> Your guide is at `~/.claude/plugins/config/claude-for-legal/legal-clinic/guides/<practice-area>.md`. Every student who uses the clinic plugin for [practice area] will have skills that follow it. Edit the file directly to change anything, or re-run `/legal-clinic:build-guide` to revise a section. You can have multiple guides — one per practice area.
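
The write in this step can be sketched with a guard against template placeholders that were never filled in. A minimal sketch, assuming every placeholder is bracketed text that is not a markdown link; `unfilled` and `write_guide` are hypothetical names.

```python
import re
from pathlib import Path

# Assumption: "[like this]" is a placeholder, while "[text](url)" is a link.
PLACEHOLDER = re.compile(r"\[[^\]\n]+\](?!\()")


def unfilled(guide: str) -> list:
    """Hypothetical helper: list bracketed placeholders left in the guide."""
    return PLACEHOLDER.findall(guide)


def write_guide(path: Path, guide: str) -> None:
    """Hypothetical helper: write the guide only when nothing is left unfilled."""
    leftovers = unfilled(guide)
    if leftovers:
        # Go back to the supervisor instead of inventing content.
        raise ValueError(f"unfilled placeholders: {leftovers}")
    # Create guides/ (and any missing parents) on first use.
    path.parent.mkdir(parents=True, exist_ok=True)
    path.write_text(guide, encoding="utf-8")
```

The pattern also catches legitimate brackets, such as those in some citations, so treat a match as a prompt to look rather than proof of a gap.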

### Step 9: Offer a test run

> Want to see how the pedagogy posture changes the experience? I'll run `/legal-clinic:draft` with a sample client letter under [posture] — you'll see what the student sees.

If the supervisor says yes, simulate the drafting skill reading the guide they just wrote and producing output under the configured posture. Walk through one full cycle so the supervisor sees exactly what a student would see.
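
What the cycle should show depends on the posture and on how many attempts the student has made. A minimal sketch based on the Step 4 descriptions; `skill_response` and its labels are hypothetical, and the opening "ask the student to draft" turn under `teach` is an assumption.

```python
def skill_response(posture: str, attempts: int) -> str:
    """Hypothetical helper: what the skill offers after `attempts` student tries."""
    if posture == "assist":
        # The skill produces the work product; the student reviews and edits.
        return "work product"
    if posture == "guide":
        # Structure first, then feedback on the substance the student adds.
        return "structure" if attempts == 0 else "feedback"
    if posture == "teach":
        if attempts == 0:
            # Assumption: the first turn only asks for a student draft.
            return "ask the student to draft"
        # Models appear only after two attempts.
        return "socratic feedback" if attempts < 2 else "socratic feedback + model"
    raise ValueError(f"unknown posture: {posture}")


# One simulated cycle: before any attempt, after one, and after two.
teach_cycle = [skill_response("teach", n) for n in range(3)]
```

Under `teach`, the simulation needs two sample student attempts before the supervisor sees the point where a model appears.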

## Output

The skill's "output" is the file written at `~/.claude/plugins/config/claude-for-legal/legal-clinic/guides/<practice-area>.md`. The conversation with the supervisor is the interview; the written guide is the artifact.

After writing, show a brief confirmation:

> **Guide written.** `[practice-area]` is now configured:
>
> - Intake: [N] custom questions, [N] red flags, [N] refer-out criteria
> - Pedagogy: [posture default], with overrides for [list if any]
> - Review gates: [summary of what routes to supervisor vs. student]
> - Cross-plugin: [N] skills wired in
>
> Students will see these changes the next time they run a clinic command for this practice area. Edit `[path]` anytime to change anything, or re-run `/legal-clinic:build-guide` to revise.
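
The `[N]` values can be counted from the written file, so the confirmation reflects what was saved. A minimal sketch, assuming the guide keeps the bold labels, `- ` bullets, and pipe table from the Step 8 template; `count_bullets` and `count_table_rows` are hypothetical names.

```python
def count_bullets(guide: str, label: str) -> int:
    """Hypothetical helper: count "- " bullets that follow a bold label."""
    count, in_list = 0, False
    for line in guide.splitlines():
        if line.startswith(f"**{label}**"):
            in_list = True
        elif in_list and line.startswith("- "):
            count += 1
        elif in_list and (count or line.strip()):
            # The list ended, or other text came before any bullet.
            break
    return count


def count_table_rows(guide: str, heading: str) -> int:
    """Hypothetical helper: count data rows in the table under `## heading`."""
    _, _, rest = guide.partition(f"## {heading}\n")
    section = rest.split("\n## ", 1)[0]
    rows = [line for line in section.splitlines() if line.startswith("|")]
    # Assumption: one table per section, with a header row and a separator row.
    return max(0, len(rows) - 2)
```

For example, `count_bullets(guide, "Red flags")` supplies the red-flag count and `count_table_rows(guide, "Cross-plugin checks")` supplies the number of skills wired in.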

## What this skill does NOT do

- **Configure the plugin globally.** Each guide covers one practice area. For plugin-wide config (supervision style, jurisdiction, practice areas), use `/legal-clinic:cold-start-interview`.
- **Author student work product.** This is supervisor-facing configuration, not a draft for a client.
- **Override the supervision style from cold-start.** The supervision model (formal queue / configurable flags / lighter-touch) is chosen during cold-start. Review gates in the guide refine that model for this practice area; they don't replace it.
- **Make a student skill skip the AI-assisted header, the confidence flags, or the verification prompts.** Those are shared-guardrail baselines. The guide changes posture, not guardrails.
