---
name: client-comms-log
description: >
  Log a client communication — call, email, text, letter, in-person, voicemail.
  Append-only per-case record with dated entries, direction, medium, summary,
  action items. Works alongside /client-letter and /status client. Use when
  logging a call or client email, reviewing a communication log, or asking
  "what did we tell [client] last time".
argument-hint: "[case-id] [--add (default) | --read | --summary | --patterns]"
---

# /client-comms-log

1. Use the workflow below.
2. Require case-id (prompt if not provided).
3. Route by flag:
   - `--add` (default): capture date, direction, medium, participants, duration, summary, action items, follow-up due date, and notes. Confirm with the user, then add the entry at the top of `~/.claude/plugins/config/claude-for-legal/legal-clinic/client-comms/[case-id]/log.md` (most recent first; existing entries are never changed).
   - `--read`: show the most recent N entries (default 5).
   - `--summary`: one-paragraph condensed read.
   - `--patterns`: scan for unanswered comms, missed follow-ups, language gaps, tone shifts, contact gaps. Supervision-oriented.
4. Integration: offer `/legal-clinic:deadlines --add` if the logged communication establishes a deadline; supply the `--summary` output to `/legal-clinic:semester-handoff` when a case is being handed off.
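
The routing in steps 2 and 3 amounts to one required case ID and four mutually exclusive modes with `--add` as the default. A minimal sketch of that rule, assuming ordinary command-line parsing stands in for how the skill reads its arguments; `route` and its `ask` parameter are hypothetical names, not part of the plugin:

```python
import argparse

MODES = ("add", "read", "summary", "patterns")


def route(argv, ask=input):
    """Hypothetical helper: return (case_id, mode) for one invocation."""
    parser = argparse.ArgumentParser(prog="client-comms-log")
    # Optional at parse time so a missing ID triggers a prompt, not an error.
    parser.add_argument("case_id", nargs="?")
    group = parser.add_mutually_exclusive_group()
    for mode in MODES:
        group.add_argument(f"--{mode}", dest="mode",
                           action="store_const", const=mode)
    parser.set_defaults(mode="add")  # no flag means --add
    args = parser.parse_args(argv)
    # `ask` is an assumed stand-in for prompting the user.
    case_id = args.case_id or ask("Case ID: ").strip()
    return case_id, args.mode
```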

---

# Client Communications Log

## Purpose

Four reasons to keep this log:

1. **Malpractice defense.** If a client claims "no one ever told me [X]," a dated entry showing otherwise is the answer. Clinical professors carry professional liability for student work; contemporaneous records protect them.
2. **Continuity at handoff.** The next semester's student takes over and reads the log; they don't re-ask the client questions already answered.
3. **Supervision visibility.** Five unreturned voicemails over six weeks is a pattern. The log surfaces patterns that individual students might not flag on their own.
4. **File retention.** Law school clinics have obligations to maintain complete client files. Communication history is part of that.

Light. Append-only. The student's job is to write a two-sentence entry after every contact; the skill formats it and appends.

## Load context

- `~/.claude/plugins/config/claude-for-legal/legal-clinic/client-comms/[case-id]/log.md` (if it exists): the log that entries are added to and read from
- `~/.claude/plugins/config/claude-for-legal/legal-clinic/CLAUDE.md`: consult only lightly; this skill is scoped to a single case

## Modes

Flag: `--add | --read | --summary | --patterns` (default: `--add`)

### `--add` (default) — log a new entry

**Inputs:**
- Case ID (required — which case)
- Date + time (default: now)
- Direction: `in` (client → clinic) | `out` (clinic → client)
- Medium: `call | email | text | letter | in-person | video | voicemail-left | voicemail-received`
- Who (student): name
- Who (client side): client name, or "third-party: [description]" if from opposing counsel, family member, etc.
- Duration / length (e.g., "10 min call", "3-paragraph email", "45 min in-person meeting")
- Summary: 2-4 sentences. What happened, what was substantive.
- Action items:
  - What the student owes the client (with deadline)
  - What the client owes the student (with expected timing)
- Follow-up due: date if applicable
- Notes: anything that matters but doesn't fit above — language used, emotional tone, family dynamic observed
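
One way these inputs could be validated and turned into a formatted entry is sketched here. The direction and medium values come from the list above; the heading and field labels follow the entry layout in `legal-clinic/client-comms/_README.md`, and the names `Entry` and `render` are this sketch's own:

```python
from dataclasses import dataclass, field
from datetime import date, datetime
from typing import Optional

DIRECTIONS = {"in", "out"}
MEDIA = {"call", "email", "text", "letter", "in-person", "video",
         "voicemail-left", "voicemail-received"}


@dataclass
class Entry:
    """Hypothetical container for the --add inputs."""
    direction: str
    medium: str
    student: str
    client_side: str  # client name, or "third-party: [description]"
    length: str
    summary: str
    when: datetime = field(default_factory=datetime.now)  # default: now
    student_owes: list[str] = field(default_factory=list)
    client_owes: list[str] = field(default_factory=list)
    follow_up: Optional[date] = None
    notes: str = ""


def render(entry: Entry) -> str:
    """Format one entry as markdown, in the client-comms/_README.md layout."""
    if entry.direction not in DIRECTIONS:
        raise ValueError(f"unknown direction: {entry.direction}")
    if entry.medium not in MEDIA:
        raise ValueError(f"unknown medium: {entry.medium}")
    lines = [
        f"## {entry.when:%Y-%m-%d %H:%M} — {entry.direction} — {entry.medium}",
        "",
        f"**Who (student):** {entry.student}",
        f"**Who (client side):** {entry.client_side}",
        f"**Duration / length:** {entry.length}",
        "**Summary:**",
        entry.summary,
        "**Action items:**",
        *(f"- {item}" for item in entry.student_owes + entry.client_owes),
    ]
    if entry.follow_up:  # date if applicable
        lines.append(f"**Follow-up due:** {entry.follow_up.isoformat()}")
    if entry.notes:  # omit the lines when there is nothing to note
        lines += ["**Notes:**", entry.notes]
    return "\n".join(lines) + "\n"
```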

**Before writing:** show the user the formatted entry and ask for confirmation. Clinic records should be reviewed before they're written, not after.

**Write** the confirmed entry to `~/.claude/plugins/config/claude-for-legal/legal-clinic/client-comms/[case-id]/log.md`. If the log doesn't exist, create it with this header:

```markdown
# Communications Log — [case name]

**Case ID:** [case-id]
**Client:** [name]
**Opened:** [YYYY-MM-DD]

Append-only. Most recent at top.

---
```

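Insert each new entry directly below the header's `---` line, so the most recent entry comes first. "Append-only" means existing entries are never edited or removed; it does not mean new entries go at the bottom.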
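
A minimal sketch of the write step, assuming the first `---` line in the file marks the end of the header. The directory is the one named above; `insert_below_header`, `add_entry`, and the `header` parameter (the filled-in header template) are hypothetical:

```python
from pathlib import Path

LOG_ROOT = Path("~/.claude/plugins/config/claude-for-legal/legal-clinic/client-comms")
SEPARATOR = "\n---\n"  # assumed: first occurrence closes the header


def insert_below_header(log_text: str, entry: str) -> str:
    """Hypothetical helper: place `entry` between header and older entries."""
    head, sep, older = log_text.partition(SEPARATOR)
    if not sep:
        raise ValueError("log header separator not found")
    # `older` is copied through unchanged, which keeps the log append-only.
    return head + sep + "\n" + entry.rstrip("\n") + "\n" + older


def add_entry(case_id: str, entry: str, header: str,
              root: Path = LOG_ROOT) -> Path:
    """Hypothetical helper: create the log if needed, then add the entry."""
    path = root.expanduser() / case_id / "log.md"
    if path.exists():
        text = path.read_text(encoding="utf-8")
    else:
        path.parent.mkdir(parents=True, exist_ok=True)
        text = header.rstrip("\n") + "\n"
    path.write_text(insert_below_header(text, entry), encoding="utf-8")
    return path
```

In this sketch "most recent" means most recently logged: a backdated entry still lands at the top, and its date field records when the contact happened.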

### `--read` — show recent entries

Print the most recent N entries (default 5). Useful when picking up a case mid-semester or before a client call.

### `--summary` — condensed read

Produce a one-paragraph summary of the log: most recent contact, total entries, most common medium, any open action items the student owes, and any unanswered communications. Feeds `/semester-handoff` and `/status`.
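
The facts behind that paragraph could be gathered as in this sketch. It assumes entries are already parsed and that a later entry names the student action items it closes (the hypothetical `opens` and `resolves` fields); `Contact` and `summary_facts` are illustrative names:

```python
from collections import Counter
from dataclasses import dataclass
from datetime import datetime
from itertools import takewhile


@dataclass
class Contact:
    """Hypothetical parsed log entry."""
    when: datetime
    direction: str
    medium: str
    opens: tuple = ()     # student action items this contact created
    resolves: tuple = ()  # earlier student action items it closed


def summary_facts(contacts: list[Contact]) -> dict:
    """Hypothetical helper: collect the facts the summary paragraph needs."""
    if not contacts:
        return {"total": 0}
    ordered = sorted(contacts, key=lambda c: c.when)
    # Past entries are never edited, so replay the log to find what is open.
    open_items = []
    for c in ordered:
        open_items = [i for i in open_items if i not in c.resolves]
        open_items.extend(c.opens)
    # Inbound contacts since the last outgoing entry.
    unanswered = list(takewhile(
        lambda c: c.direction == "in",
        reversed(ordered)))
    return {
        "total": len(ordered),
        "most_recent": ordered[-1].when,
        "common_medium": Counter(c.medium for c in ordered).most_common(1)[0][0],
        "open_student_items": open_items,
        "unanswered": len(unanswered),
    }
```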

### `--patterns` — flag concerns across the log

Scan for:

- **Unanswered communications from client.** Client called or emailed N times without a response entry.
- **Missed follow-up.** Action item with follow-up due date, and no later entry resolving it.
- **Language / accommodation issues.** Client language noted as non-English; check whether outgoing communications have been in that language.
- **Escalation patterns.** Client tone shifting (frustrated / distressed) across entries.
- **Gaps.** Long stretches with no contact on an active case.

This is a supervision tool. Clinical professors who run `--patterns` on each of their cases can see which students might need support.
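
Four of the five checks can be expressed mechanically; escalation needs a reading of the summaries and notes, so this sketch leaves it out. The `entry_id`, `resolves`, `language`, and `third_party` fields are hypothetical, as are the names `Entry` and `scan`, and the caller supplies the gap length:

```python
from dataclasses import dataclass
from datetime import date
from typing import Optional


@dataclass
class Entry:
    """Hypothetical parsed log entry."""
    entry_id: int
    day: date
    direction: str
    medium: str
    language: str = "English"
    follow_up_due: Optional[date] = None
    resolves: Optional[int] = None  # entry_id of the follow-up this closes
    third_party: bool = False


def scan(entries, today, client_language, gap_days):
    """Return flags for a newest-first log."""
    flags = []
    # Reverse first so same-day entries keep the order they were logged in.
    ordered = sorted(reversed(entries), key=lambda e: e.day)
    with_client = [e for e in ordered if not e.third_party]

    # Unanswered: any outgoing entry resets the count.
    waiting = 0
    for e in with_client:
        waiting = waiting + 1 if e.direction == "in" else 0
    if waiting:
        flags.append(f"unanswered: {waiting}")

    # Missed follow-up: past due and not closed by any entry.
    closed = {e.resolves for e in ordered if e.resolves is not None}
    for e in ordered:
        due = e.follow_up_due
        if due and due < today and e.entry_id not in closed:
            flags.append(f"missed follow-up: entry {e.entry_id}")

    # Language: outgoing contact not in the client's language.
    for e in with_client:
        if e.direction == "out" and e.language != client_language:
            flags.append(f"language: entry {e.entry_id}")

    # Gaps: between client contacts, and from the last one to today.
    days = [e.day for e in with_client] + [today]
    for earlier, later in zip(days, days[1:]):
        if (later - earlier).days > gap_days:
            flags.append(f"gap: {earlier} to {later}")
    return flags
```

The flags are prompts for a supervisor to look closer, not findings: an apparent gap may only mean a contact was never logged.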

## Integration

- **`/client-letter`:** after generating and sending a letter, offer to log it as an outgoing comm.
- **`/status client`:** when producing a client-facing status summary, offer to log it (often these summaries go to clients).
- **`/client-intake`:** first entry in every new case's log is the intake contact.
- **`/semester-handoff`:** handoff memos read `--summary` for each case to populate the communications-history section.
- **`/deadlines`:** if a communication established a deadline ("client said they need to respond by Friday"), offer to run `/deadlines --add`.

## What this skill does not do

- **Store substantive legal analysis.** That lives in intake, memo, and status files. The log is communication record — facts of contact, not legal strategy.
- **Auto-log from outside systems.** If the clinic uses a case management system (Clio), an integration could pull call logs and emails automatically. That's a future add; not v1.
- **Edit past entries.** Append-only. If an entry is wrong, write a new entry referencing and correcting it. The integrity of the log depends on not rewriting history.
- **Enforce log discipline.** If a student doesn't log a call, the skill can't know. Log hygiene is a clinic-culture problem; the skill just makes logging easy.
- **Handle privileged or attorney-only notes.** If the student needs to record strategic thinking, that goes in the case's internal analysis file, not the comms log.
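
The no-edits rule still leaves room to fix mistakes: the correction is its own dated entry that points back to the original. A sketch of what one might contain, assuming entries are identified by their timestamp; the heading layout and `correction_entry` are hypothetical:

```python
from datetime import datetime
from typing import Optional


def correction_entry(original_when: datetime, was: str, should_be: str,
                     student: str, now: Optional[datetime] = None) -> str:
    """Hypothetical helper: build a new entry that corrects an earlier one."""
    now = now or datetime.now()
    # Assumed layout. The original entry is referenced, never modified.
    return "\n".join([
        f"## {now:%Y-%m-%d %H:%M} | correction",
        "",
        f"- **Corrects entry:** {original_when:%Y-%m-%d %H:%M}",
        f"- **Logged as:** {was}",
        f"- **Should read:** {should_be}",
        f"- **Corrected by:** {student}",
    ]) + "\n"
```

Keeping both the original wording and the fix shows what was recorded, when it was corrected, and by whom.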
