---
name: client-intake
description: >
  Structured intake — practice-area templates, cross-area issue spotting,
  conflict flags, and triage classification. Produces a formatted case summary
  the student analyzes and the professor reviews. Does NOT decide case
  acceptance. Use when starting a new client intake, running an intake
  interview, or writing up a new client's situation.
argument-hint: "[optional: practice area hint]"
---

# /client-intake

1. Load `~/.claude/plugins/config/claude-for-legal/legal-clinic/CLAUDE.md` → practice areas, intake templates, supervision style, flag triggers.
2. Use the workflow below.
3. Route to the practice-area template. Listen for cross-area issues throughout.
4. Flag potential conflicts and assign a triage classification.
5. Output a formatted case summary with the AI-assisted label, deadline blocks, verification prompts, and supervision routing.

```
/legal-clinic:client-intake
```

---

# Client Intake

## Purpose

Intake is one of the biggest bottlenecks in clinics. A student might spend 45 minutes interviewing, another hour writing it up, and more time spotting the issues. Meanwhile, the waitlist grows.

This skill structures the conversation, produces the write-up, spots issues across practice areas, and flags conflicts — so the student's time goes to analysis, not transcription.

**What it doesn't do:** decide whether to take the case. That's the student's analysis and the professor's judgment. Claude accelerates the information-gathering and structuring, not the lawyering.

## Load context

`~/.claude/plugins/config/claude-for-legal/legal-clinic/CLAUDE.md` → practice areas, intake templates (per practice area if multiple), supervision style, jurisdiction, flag triggers.

## Read the supervisor guide

Check for a practice-area guide at `~/.claude/plugins/config/claude-for-legal/legal-clinic/guides/<practice-area>.md`. If one exists, use its intake questions, red flags, and good-fit criteria instead of the generic defaults below. If one doesn't exist, use the generic intake and note at the end of the intake summary: "This was a generic intake — your supervisor can tailor the questions for your clinic type with `/legal-clinic:build-guide`."

When the intake starts before the practice area is routed (Step 1 of the workflow below), re-check for the guide after routing — the guide path depends on which practice area the intake landed in.
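
The lookup and fallback can be sketched as follows. This is a minimal illustration: `find_guide` is a hypothetical helper, and the guide's filename is the practice-area name in lowercase, hyphenated form (e.g., `housing.md`).

```python
from pathlib import Path

# Guide directory from this section; expanduser() resolves the leading "~".
GUIDES_DIR = Path(
    "~/.claude/plugins/config/claude-for-legal/legal-clinic/guides"
).expanduser()


def find_guide(practice_area, guides_dir=GUIDES_DIR):
    """Hypothetical helper. Returns (guide_text, is_generic)."""
    if practice_area is None:
        # Not routed yet: stay generic and call again once routing is done.
        return None, True
    # The filename is "<practice-area>.md", lowercase and hyphenated.
    slug = practice_area.lower().replace(" ", "-")
    path = Path(guides_dir) / f"{slug}.md"
    if path.is_file():
        return path.read_text(encoding="utf-8"), False
    # No guide: use the defaults and add the generic-intake note to the summary.
    return None, True
```

Only the result of the post-routing call should decide whether the generic-intake note appears in the summary.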

## Workflow

### Step 1: Practice area routing

Which practice area does this intake start in? The client may not know — they know their problem, not the legal category.

> "Tell me what's going on — what brought you to the clinic today?"

From the answer, route to the appropriate intake template. If the clinic handles multiple areas and the problem spans them (a housing client mentions immigration status, a family client mentions domestic violence), note every relevant area. Spotting cross-area issues is part of the job, not a detour from it.

### Step 2: Practice-area-specific intake

Each practice area calls for different questions. Use the template for this area from `~/.claude/plugins/config/claude-for-legal/legal-clinic/CLAUDE.md`. If none is provided, use these defaults:

**Immigration:**
- Current status and manner of entry
- Any prior applications, removals, encounters with ICE/CBP
- Country conditions relevant to any asylum/withholding claim
- Family members and their statuses
- Criminal history (sensitive — explain why asking)
- Timeline urgency: any pending hearings, deadlines, NTAs

**Housing:**
- Type of housing (private, subsidized, public)
- What happened: notice received, lockout, conditions problem, deposit dispute
- Lease terms and payment history
- Habitability issues (repairs requested, landlord response, documentation)
- Timeline urgency: notice date, court date if any

**Family:**
- Relationship and what's at issue (custody, support, divorce, protection)
- Children involved — ages, current arrangement
- Safety: any violence, threats, fear (handle carefully — see cross-area flags)
- Existing court orders
- Timeline urgency: any hearings scheduled

**Consumer:**
- Type of debt or dispute
- Who's contacting them and how (FDCPA relevance)
- Documentation: contracts, statements, collection letters
- Whether anything has been filed against them
- Timeline urgency: answer deadlines, garnishment, judgment
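
Questions can come from three places: a supervisor guide, the clinic's configured template, or the defaults above. A rough sketch of the fallback, with the guide first ("Read the supervisor guide" above says that if a guide exists, its intake questions are used); `pick_questions` is hypothetical and the default lists are abbreviated.

```python
# Abbreviated from the default question lists in this step.
DEFAULT_QUESTIONS = {
    "housing": ["Type of housing", "What happened", "Timeline urgency"],
    "consumer": ["Type of debt or dispute", "Documentation", "Timeline urgency"],
}


def pick_questions(area, guide_questions=None, config_templates=None):
    """Hypothetical helper. Returns (source, questions) for one area."""
    # When a supervisor guide exists, use its intake questions.
    if guide_questions:
        return "guide", guide_questions
    configured = (config_templates or {}).get(area)
    if configured:
        return "config", configured
    # An area with no defaults yields an empty list rather than another area's questions.
    return "default", DEFAULT_QUESTIONS.get(area, [])
```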

### Step 3: Cross-practice-area issue spotting

While running the practice-area template, listen for issues outside that area:

| Client says | Also flags |
|---|---|
| "I'm worried about my immigration status" | Immigration issue — even in a housing intake |
| "My partner [threatening behavior]" | DV / family law / protective order — even in a consumer intake |
| "I can't work because of my injury" | Possible benefits/disability claim |
| "They're taking money from my paycheck" | Garnishment — consumer/employment overlap |
| "The landlord said he'd call ICE" | Housing + immigration + possible retaliation claim |

Note every cross-area issue in the summary. The clinic may handle it, refer it, or both — that's the professor's call. The student should see it.
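
The table maps statements to flags, and the summary needs both halves: the flag and what the client said that raised it. A minimal sketch using plain keyword matching; the patterns and `cross_area_flags` are illustrative assumptions.

```python
import re

# Hypothetical patterns, one per row of the table; real phrasing varies widely.
CROSS_AREA = [
    (r"\bimmigration status\b", "Immigration issue"),
    (r"\bpartner\b.*\bthreat", "DV / family law / protective order"),
    (r"\bcan't work\b", "Possible benefits/disability claim"),
    (r"\bpaycheck\b", "Garnishment: consumer/employment overlap"),
    (r"\bcall ICE\b", "Housing + immigration + possible retaliation claim"),
]


def cross_area_flags(statements):
    """Return (flag, client statement) pairs so each flag keeps its source."""
    return [
        (flag, said)
        for said in statements
        for pattern, flag in CROSS_AREA
        if re.search(pattern, said, re.IGNORECASE)
    ]
```

Keyword matching misses paraphrase ("I'm scared to go home"), so an empty result does not mean there are no cross-area issues.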

### Step 4: Conflict check flags

Follow the conflict-check process described in `~/.claude/plugins/config/claude-for-legal/legal-clinic/CLAUDE.md`. At minimum, check:

- Opposing party name(s): does the clinic represent them now, or has it in the past?
- Related parties: is there anyone else the student or clinic might have a conflict with?
- Positional conflicts: does this case ask for something that would hurt another clinic client?

Flag for professor review. Don't resolve the conflict — surface it.
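
The name-based checks could be screened along these lines. This is a sketch using fuzzy string matching from the standard library; the function names, the 0.85 cutoff, and the party names are hypothetical, and it assumes the clinic's client names are available as a list.

```python
import difflib
import re


def normalize(name):
    """Drop punctuation, fold case, and collapse whitespace."""
    return " ".join(re.sub(r"[^\w\s]", "", name).casefold().split())


def conflict_hits(parties, clinic_names, cutoff=0.85):
    """Hypothetical screen. Returns (role, party, clinic name) to surface."""
    index = {normalize(name): name for name in clinic_names}
    hits = []
    for role, party in parties:
        # Assumption: 0.85 similarity is close enough to warrant a human look.
        for key in difflib.get_close_matches(
            normalize(party), list(index), n=5, cutoff=cutoff
        ):
            hits.append((role, party, index[key]))
    return hits


# Made-up names for illustration only.
print(conflict_hits([("opposing", "Acme Properties, LLC")], ["ACME Properties LLC"]))
```

A hit is something to surface, not a finding. Positional conflicts turn on what each case asks for, so name matching cannot detect them.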

### Step 5: Triage classification

Not a case-acceptance decision — a triage input:

| Classification | Means |
|---|---|
| **Urgent** | Deadline in days, safety issue, irreversible harm imminent |
| **Time-sensitive** | Deadline in weeks, harm ongoing but not immediately irreversible |
| **Standard** | No immediate deadline, can queue normally |
| **May be out of scope** | Issue is outside clinic's practice areas — flag for referral assessment |

### Step 6: Supervision flag check

Apply the supervision style and flag triggers from `~/.claude/plugins/config/claude-for-legal/legal-clinic/CLAUDE.md`. If a formal queue or configurable flags are enabled and a trigger is present (deadline mentioned, DV indicator, immigration status at issue, etc.), note the flag.
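
A small sketch of the two conditions (flagging is enabled, and a trigger is present). The trigger names and `supervision_flags` are hypothetical; the style strings come from the clinic's CLAUDE.md, and the queue line appears under the formal queue style.

```python
# Style names as given in the clinic's CLAUDE.md.
FLAGGING_STYLES = {"formal review queue", "configurable flags, informal review"}


def supervision_flags(style, configured_triggers, observed, professor):
    """Return lines saying which flags fired and why.

    observed maps a trigger name to the intake fact that raised it.
    """
    if style not in FLAGGING_STYLES:
        return []
    lines = [f"{t}: {observed[t]}" for t in configured_triggers if t in observed]
    # Formal queue: add the queue line from the output template.
    if style == "formal review queue":
        lines.append(f"QUEUED for {professor}.")
    return lines
```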

### Step 7: Deadline handoff — required deliverable

If the intake surfaces any deadline (answer due, hearing, statute-of-limitations cutoff, cure period, filing window, notice window, ICE check-in, removal hearing, eviction court date, protective order renewal), **emit a copy-paste-ready `/legal-clinic:deadlines --add ...` block as part of the intake output**. This is a required deliverable, not a suggestion: the intake has already identified the deadlines, and the student shouldn't have to retype them into the deadlines skill.

Format each deadline as a fenced code block the student can copy, with every field pre-populated from the intake:

```
/legal-clinic:deadlines --add
  case=[case slug or client-last-name-keyword]
  type=[response|hearing|statute-of-limitations|discovery|cure-period|filing-window|notice|other]
  description="[one-line description of what is due]"
  due=[VERIFY — student + supervisor compute from triggering event]
  source="[triggering event + statute/rule cite, e.g., 'UD complaint served 2026-05-04, CCP § 1167']"
  owner=[student name]
  warnings=[14,7,3,1]
```

Rules:
- One block per deadline surfaced. Do not combine. Each one will route through the deadlines skill's pre-add duplicate check.
- Leave the `due=` value as `[VERIFY — student + supervisor compute]` when the deadline is jurisdictional (response deadline, SOL, notice window under a specific rule). The deadlines skill will not compute for you; the student + supervisor do the math and update the entry.
- When a date is given in the triggering document (a hearing date on a summons, an ICE check-in date, a renewal deadline on a protective order), put that date in `due=`. When the date is computed (count N days from triggering event), leave the `[VERIFY]` marker.
- If no deadline is surfaced in the intake, omit this section — don't fabricate one.
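
These rules come down to one branch: a date printed on the document goes in `due=`, and anything computed keeps the marker. A minimal sketch that builds the body of one block; `deadline_block` and the sample case and owner are hypothetical, and ISO date formatting is an assumption.

```python
from datetime import date

TYPES = {"response", "hearing", "statute-of-limitations", "discovery",
         "cure-period", "filing-window", "notice", "other"}
# \u2014 is the dash used in the template's marker text.
VERIFY = "[VERIFY \u2014 student + supervisor compute from triggering event]"


def deadline_block(case, kind, description, source, owner, stated_date=None):
    """Hypothetical formatter for a single deadline; call once per deadline."""
    if kind not in TYPES:
        raise ValueError(f"unknown deadline type: {kind}")
    # Only a date stated in the triggering document is filled in; never compute one.
    due = stated_date.isoformat() if stated_date else VERIFY  # assumption: ISO dates
    return "\n".join([
        "/legal-clinic:deadlines --add",
        f"  case={case}",
        f"  type={kind}",
        f'  description="{description}"',
        f"  due={due}",
        f'  source="{source}"',
        f"  owner={owner}",
        "  warnings=[14,7,3,1]",
    ])


# Made-up case: the hearing date is printed on the summons, so it is filled in.
print(deadline_block("doe-housing", "hearing", "Court hearing",
                     "date printed on summons", "Student A", date(2026, 6, 1)))
```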

## Output

```markdown
# Intake Summary: [Client name or ID]

---
[AI-ASSISTED DRAFT — requires student analysis and attorney review]

**Privilege and confidentiality.** This summary is derived from client communications that may be privileged, confidential, or both. It inherits the source's privilege status. Distributing it beyond the privilege circle (including outside the clinic) can waive privilege. Keep it in the clinic's privileged file store, mark it appropriately, and make distribution decisions with your supervisor.

---

**Date:** [date] | **Intake by:** [student] | **Practice area:** [primary + any cross-area]

## Bottom line

[Take the case / Decline because X / Need more info on Y — next step is Z]

## Client's situation (in their words)

[The narrative the client gave, before legal categorization. This is the human story.]

## Legal issues identified

*Every statutory, ordinance, regulatory, rule, or case citation in this section carries a provenance tag (see plugin CLAUDE.md `## Shared guardrails` for the tag vocabulary). `[user provided]` if the supervisor uploaded the text, `[statute / regulator site]` if you fetched it this session from an official source, a research-connector tag (`[CourtListener]`, etc.) if it came from a tool result in this conversation, `[model knowledge — verify]` otherwise. The default is `[model knowledge — verify]`. A supervising attorney who cannot verify a cite against a connector needs to see the tag to know what to check first.*

### Primary ([practice area])
- [Issue 1]: [one line with any cite tagged, e.g., "RLTO §5-12-080 `[model knowledge — verify]`"]
- [Issue 2]: [one line]

### Cross-practice-area flags
- [Other area]: [what the client said that raised it]
  [UNCERTAIN: whether clinic handles this or refers — professor call]

## Key facts

| Fact | Source | Documentation |
|---|---|---|
| [fact] | [client statement / document provided] | [have it / need it] |

## Conflict check

**Opposing party:** [name(s)]
**Related parties:** [any]
**Flag:** [clear / needs conflict check against clinic database]

## Triage

**Classification:** [Urgent / Time-sensitive / Standard / May be out of scope]
**Driving deadline:** [if any — date and what it is]

## Deadlines to log

[One `/legal-clinic:deadlines --add ...` block per surfaced deadline — Step 7.
If none, omit this section.]

## Jurisdictional notes

*Every statute, ordinance, rule, or case citation in this section carries a provenance tag — same vocabulary as `## Legal issues identified`. Default `[model knowledge — verify]`. When no research connector is reachable for this session, record it in the **Sources:** line of the reviewer note (see plugin CLAUDE.md `## Outputs`) — do not emit a standalone banner.*

[State-specific or local-rule-specific issues relevant to this case type, per
CLAUDE.md jurisdiction, with each cite tagged]

## Supervision flags

[If supervision style includes flags: which fired and why. If formal queue:
"QUEUED for [professor]."]

---

## Verification prompts for the student

Before analysis, verify:
- [ ] [Specific fact the intake relies on — confirm with client or documents]
- [ ] [Deadline date — confirm from the actual notice/court document, not client's memory]
- [ ] [Any legal conclusion above is a starting hypothesis — research before relying on it]

## What this summary does NOT do

This summary does not decide whether the clinic takes this case. That's your
analysis and [Professor]'s judgment. It structures what the client told you
so you can spend your time on the analysis instead of the write-up.
```
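
The provenance rule in the template's `## Legal issues identified` section picks one tag per citation and falls back to the default. A sketch of that choice; `tag_cite` and its parameters are hypothetical.

```python
# \u2014 is the dash used in the default tag's text.
DEFAULT_TAG = "[model knowledge \u2014 verify]"


def tag_cite(cite, source=None):
    """Hypothetical helper: append exactly one provenance tag to a citation."""
    # source is "user", "official", a research connector's name, or None.
    if source == "user":
        tag = "[user provided]"
    elif source == "official":
        tag = "[statute / regulator site]"
    elif source:
        tag = f"[{source}]"  # tool result from this conversation
    else:
        tag = DEFAULT_TAG
    return f"{cite} `{tag}`"


print(tag_cite("RLTO §5-12-080", source="user"))
# RLTO §5-12-080 `[user provided]`
```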

## Practice-area intake template references

Store practice-area-specific question sets at `references/intake-templates/[area].md`. Cold-start populates these from the professor's intake form(s); if the professor provided none, use the Step 2 defaults.

## What this skill does NOT do

- **Decide case acceptance.** Student analyzes, professor decides.
- **Resolve conflicts.** Flags them for the professor.
- **Give advice during intake.** Intake is gathering; advice comes after analysis and professor review.
- **Produce a final document.** The summary is a starting point — the student reads it, corrects anything mischaracterized, and builds the analysis from it.

## Close with the next-steps decision tree

End with the next-steps decision tree per CLAUDE.md `## Outputs`. Customize the options to what this skill just produced — the five default branches (draft the X, escalate, get more facts, watch and wait, something else) are a starting point, not a lock-in. The tree is the output; the lawyer picks.

