# Practice-Area Intake Templates

This directory is populated at cold-start from the professor's intake form(s). If no
forms are provided, `/client-intake` uses the default question sets in Step 2 of
`client-intake/SKILL.md`.

There is one file per practice area the clinic handles, each covering the topics listed:

- `immigration.md`: status, entry, prior applications, country conditions, family, criminal history, timeline
- `housing.md`: housing type, what happened, lease/payment, habitability, timeline
- `family.md`: relationship, children, safety, existing orders, timeline
- `consumer.md`: debt type, who is contacting the client, documentation, anything filed against the client, timeline

Each template lists the questions to ask, in the order to ask them, with notes on
handling sensitive topics (e.g., for criminal history in an immigration intake,
explain why you are asking).
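
As a rough sketch of that shape, `immigration.md` might look like the fragment here. The
seven topics and the note about explaining the criminal history question come from this
README. The headings and the wording of every question are sample text; a real template
would take its questions from the professor's form.

```markdown
# Immigration Intake

<!-- Sample headings and question wording, for illustration only. -->

## 1. Status
- What is your current immigration status, as you understand it?

## 2. Entry
- When and how did you enter the country?

## 3. Prior applications
- Have you filed any immigration applications before? What happened with them?

## 4. Country conditions
- What is the situation in your home country, and how has it affected you?

## 5. Family
- Who is in your immediate family, and where do they live?

## 6. Criminal history
> Sensitive: explain why you are asking before you ask.

- Have you ever been arrested, charged, or convicted?

## 7. Timeline
- Are there any upcoming dates or deadlines you know of?
```

Placing the note on sensitive handling directly above the question it governs means the
interviewer reads it before asking, rather than finding it at the end of the file.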
