---
name: client-letter
description: >
  Routine client correspondence from templates — appointment confirmations,
  document requests, brief "we filed it" updates. Plain language, required
  elements, supervision routing. NOT substantive advice. Use when a student
  needs to send routine correspondence, an appointment confirmation, a
  document request letter, or a brief status note to a client.
argument-hint: "[appointment | doc-request | update]"
---

# /client-letter

1. Load `~/.claude/plugins/config/claude-for-legal/legal-clinic/CLAUDE.md` → plain-language standards, supervision style, clinic contact info.
2. Use the templates and workflow below.
3. Match the requested letter type to its template, then run the plain-language check.
4. Output the draft with the AI-assisted label outside the letter body, and apply supervision routing.

Scope: routine only. Substantive advice → `/status client` or a conversation with the professor.

```
/legal-clinic:client-letter appointment
```

```
/legal-clinic:client-letter doc-request
```

---

# Client Letter: Routine Correspondence

## Purpose

Clinics send a lot of routine correspondence: "your appointment is Tuesday at 2pm," "please bring your lease," "we filed your answer." This skill handles those from templates so students aren't typing the same letter every week.

**Scope: routine only.** Substantive advice, bad news, and case strategy belong in `/status client` or a conversation, not a template letter.

## Load context

Read `~/.claude/plugins/config/claude-for-legal/legal-clinic/CLAUDE.md` → plain-language standards, supervision style, clinic contact info.

## Pedagogy check

Read the supervisor guide for this practice area at `~/.claude/plugins/config/claude-for-legal/legal-clinic/guides/<practice-area>.md`. Check the `pedagogy_posture` setting:

- **`guide` (default):** Produce the structure and the checklist (required elements, plain-language targets, sign-off per student practice rule). Ask the student to draft each section. Give feedback on their draft (register, reading level, required elements, what they missed). Offer to fill a section only when the student has tried once.
- **`assist`:** Produce the letter. Flag items for student review. The student edits and learns by reviewing.
- **`teach`:** Don't produce the letter. Ask the student to draft it. Give feedback. Ask leading questions when they're stuck. Only show a model paragraph after two attempts, and only the section they're stuck on. Track what they got right and wrong so the supervisor can see progress.

If no guide exists, or the guide doesn't set a posture, use `guide`.

Whatever the posture, the output always includes: "**Pedagogy mode: [assist/guide/teach]** — set by your supervisor's guide. This means I [description of what the student did vs what the skill did]."
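
The lookup and its fallbacks can be sketched as below. This is a minimal sketch. A guide written by `/legal-clinic:build-guide` states the setting as `pedagogy_posture_default: <value>`, with an optional per-document override `pedagogy_posture_client_letter: <value>`. The name `resolve_posture` is hypothetical.

```python
import re
from pathlib import Path

DEFAULT_POSTURE = "guide"

# The client-letter override first, then the practice-area default.
POSTURE_KEYS = ("pedagogy_posture_client_letter", "pedagogy_posture_default")


def resolve_posture(guides_dir: Path, practice_area: str) -> str:
    """Hypothetical helper: return the posture to use for a practice area."""
    guide = guides_dir / f"{practice_area}.md"
    if not guide.is_file():
        return DEFAULT_POSTURE  # no guide for this practice area

    text = guide.read_text(encoding="utf-8")
    for key in POSTURE_KEYS:
        match = re.search(rf"{key}[ \t]*:[ \t]*(\w+)", text)
        if match is not None:
            return match.group(1).lower()

    return DEFAULT_POSTURE  # guide exists but sets no posture
```

Both fallback paths land on `guide`, so a missing file or an unset posture never switches the skill into producing the whole letter.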

## Sign-off and student-attorney disclosure

Check your jurisdiction's student practice rule for disclosure language required in letters signed by a law student. Some jurisdictions require specific forms; most require that the student identify themselves as a law student / certified legal intern and name the supervising attorney. The templates below use a generic sign-off; conform it to your rule before sending.

## Letter types

> **Review label goes OUTSIDE the letter.** The `[AI-ASSISTED DRAFT — requires review per plugin config supervision step]` tag is a note to the student, not part of the letter body. Place it above the rendered template (or in a header the student deletes before sending), never inside the fenced letter content. If it ends up in the client-facing copy, the skill has failed.
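
One way to keep the label out of the letter is to never store it in the letter text at all. A minimal sketch, assuming templates mark fields as `[Name]`; `Draft`, `fill_template`, and the sample client name are hypothetical.

```python
import re
from dataclasses import dataclass

REVIEW_LABEL = (
    "[AI-ASSISTED DRAFT \u2014 requires review per plugin config supervision step]"
)

# Assumption: fields look like [Name]. Only innermost brackets are matched.
PLACEHOLDER = re.compile(r"\[([^\[\]]+)\]")


@dataclass(frozen=True)
class Draft:
    """Hypothetical container: holds the letter body only, never the label."""

    body: str

    def student_view(self) -> str:
        # The label is added above the letter only when shown to the student.
        return f"{REVIEW_LABEL}\n\n{self.body}"

    def client_copy(self) -> str:
        return self.body


def fill_template(template: str, fields: dict[str, str]) -> Draft:
    """Fill known placeholders; leave unknown ones visible for the student."""
    body = PLACEHOLDER.sub(lambda m: fields.get(m.group(1), m.group(0)), template)
    return Draft(body)


# Hypothetical usage: [date] has no value, so it stays as a prompt.
draft = fill_template("Dear [Client],\n\n**Date:** [date]", {"Client": "Ms. Example"})
print(draft.student_view())
```

Because the label exists only in the student view, there is nothing to strip from the client copy and nothing to forget.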

### Appointment confirmation

*Review label for the student (not for the client — strip before sending):*
`[AI-ASSISTED DRAFT — requires review per plugin config supervision step]`

```markdown
Dear [Client],

This confirms your appointment with [Clinic name]:

**Date:** [date]
**Time:** [time]
**Where:** [address / room / or "by phone at [number]"]
**With:** [student name]

**Please bring:** [documents needed — from case notes or leave as prompt
for student to fill]

If you need to reschedule, call us at [clinic phone] at least 24 hours before.

[Student name]
Law Student, Certified Legal Intern
Under the supervision of [Supervising Attorney]
[Clinic name] | [phone] | [hours]
```

### Document request

*Review label for the student (not for the client — strip before sending):*
`[AI-ASSISTED DRAFT — requires review per plugin config supervision step]`

```markdown
Dear [Client],

To move your case forward, we need the following documents from you:

- [Document 1 — e.g., "Your lease agreement"]
- [Document 2 — e.g., "The notice you received from your landlord"]
- [Document 3]

**How to get them to us:** [drop off at clinic / email to [address] / bring
to next appointment]

**Please send by:** [date — if there's a deadline, say why: "We need these
by [date] so we can file your answer before the court deadline."]

If you don't have some of these or aren't sure what we mean, call us at
[clinic phone] and we can help.

[Student name]
Law Student, Certified Legal Intern
Under the supervision of [Supervising Attorney]
[Clinic name] | [phone] | [hours]
```

### Brief status update

For routine "we filed it" / "we're waiting" updates. (Fuller status updates → `/status client`.)

*Review label for the student (not for the client — strip before sending):*
`[AI-ASSISTED DRAFT — requires review per plugin config supervision step]`

```markdown
Dear [Client],

Quick update: [one-line what happened — "We filed your answer with the court
on [date]" / "We sent the demand letter to your landlord on [date]"].

**What's next:** [one line — "We're waiting for their response" / "The court
will schedule a hearing and let us know the date"].

You don't need to do anything right now. We'll let you know when we do.

[Student name]
Law Student, Certified Legal Intern
Under the supervision of [Supervising Attorney]
[Clinic name] | [phone] | [hours]
```

## Before sending

Sending a letter to a client is a consequential action. This plugin's gate is the supervision workflow described under `## Supervision style` in `~/.claude/plugins/config/claude-for-legal/legal-clinic/CLAUDE.md`, reinforced by the Part 0 role check, which confirms that a licensed supervising attorney owns the clinic setup. The gate applies to routine letters too: every letter clears review before it leaves the clinic.

Before sending any of the letters above, confirm:

1. The draft has been reviewed per the supervision protocol in `~/.claude/plugins/config/claude-for-legal/legal-clinic/CLAUDE.md` (queue / flag / lighter-touch).
2. All internal review labels (`[AI-ASSISTED DRAFT]`, any `[VERIFY]` or `[FACT NEEDED]` tags) have been removed from the client-facing copy.
3. The sign-off conforms to your jurisdiction's student practice rule for law-student-signed correspondence.
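
Item 2 is mechanical enough to scan for. A minimal sketch, assuming a tag may carry trailing text inside its brackets (for example `[VERIFY: hearing date]`); `find_internal_tags` is a hypothetical name.

```python
import re

# Assumption: a tag may have extra text before its closing bracket.
INTERNAL_TAG = re.compile(r"\[(?:AI-ASSISTED DRAFT|VERIFY|FACT NEEDED)[^\]]*\]")


def find_internal_tags(client_copy: str) -> list[str]:
    """Hypothetical helper: list internal review tags left in the letter."""
    return INTERNAL_TAG.findall(client_copy)


# Hypothetical letter text with one tag still in place.
letter = "Dear Client,\n\nYour hearing is on [VERIFY: hearing date]."
for tag in find_internal_tags(letter):
    print(f"Resolve and remove before sending: {tag}")
```

An empty result means only that no tag text remains. It says nothing about items 1 and 3, or about whether the flagged facts were actually checked.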

**This is a student draft for supervising-attorney review, not a final letter.** Sending it has legal consequences for the client and may constitute legal advice or communication on the client's behalf. A licensed supervising attorney reviews, edits, and signs off before the letter leaves the clinic. Do not send without supervisor approval.

## Plain-language check

Apply the standards in `~/.claude/plugins/config/claude-for-legal/legal-clinic/CLAUDE.md`: short sentences, no jargon, and the clinic's reading-level target. If a template above includes a legal term the client might not know, explain it the first time it appears: "We filed your 'answer.' That's the document that tells the court your side of the story."
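
A rough first pass over those standards might look like this. It is a sketch, assuming reading level is measured with the Flesch-Kincaid grade formula (the clinic config may use another measure) and using a vowel-group heuristic for syllables. The function names, thresholds, and term list are hypothetical; real targets come from the config.

```python
import re

WORD = re.compile(r"[A-Za-z']+")


def count_syllables(word: str) -> int:
    """Approximate syllables as vowel groups, dropping a silent final 'e'."""
    word = word.lower()
    count = len(re.findall(r"[aeiouy]+", word))
    if count > 1 and word.endswith("e") and not word.endswith("le"):
        count -= 1
    return max(count, 1)


def split_sentences(text: str) -> list[str]:
    # Naive split on end punctuation; abbreviations like "Ms." split too.
    return [s.strip() for s in re.split(r"[.!?]+", text) if WORD.search(s)]


def fk_grade(text: str) -> float:
    """Flesch-Kincaid grade level (assumed measure, not set by this skill)."""
    words = WORD.findall(text)
    if not words:
        return 0.0
    syllables = sum(count_syllables(w) for w in words)
    words_per_sentence = len(words) / len(split_sentences(text))
    return 0.39 * words_per_sentence + 11.8 * syllables / len(words) - 15.59


def plain_language_flags(
    text: str, max_grade: float, max_words: int, legal_terms: list[str]
) -> list[str]:
    """Hypothetical check: return notes for the student to review."""
    flags = []
    grade = fk_grade(text)
    if grade > max_grade:
        flags.append(f"reading level {grade:.1f} is above target {max_grade}")
    for sentence in split_sentences(text):
        if len(WORD.findall(sentence)) > max_words:
            flags.append(f"long sentence: {sentence}")
    for term in legal_terms:
        # Finds the term only; it cannot tell whether it was explained.
        if re.search(rf"\b{re.escape(term)}\b", text, re.IGNORECASE):
            flags.append(f"explain on first use: {term}")
    return flags


# Hypothetical thresholds and term list.
print(plain_language_flags("We filed your answer.", 6.0, 20, ["answer", "motion"]))
```

Scores on letters this short are noisy, so the flags are prompts for the student's own read-through rather than a pass/fail result.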

## Supervision routing

Per `~/.claude/plugins/config/claude-for-legal/legal-clinic/CLAUDE.md`. Routine correspondence may or may not be a flag trigger depending on the supervision style the professor chose. If lighter-touch: these go out after student review without a queue step. If formal queue: even routine letters queue.
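
The routing decision can be sketched as a small lookup. The config names the three styles `formal review queue`, `configurable flags, informal review`, and `lighter-touch` and lists the flag triggers (for example, "Any deadline mentioned"); `route_letter`, its parameters, and its return values are hypothetical.

```python
def route_letter(style: str, trigger_hit: bool = False) -> str:
    """Hypothetical helper: pick the routing step for a routine letter."""
    if style == "formal review queue":
        return "queue"  # formal queue: even routine letters queue
    if style == "configurable flags, informal review":
        # Flag when the letter hits one of the triggers listed in the config.
        return "flag" if trigger_hit else "no-queue"
    if style == "lighter-touch":
        return "no-queue"  # student review, no queue step
    raise ValueError(f"unknown supervision style: {style!r}")
```

The function decides only which routing step the letter takes. The checks under `## Before sending` are separate from it.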

## What this skill does NOT do

- **Substantive advice.** If the letter would say "here's what I think about your case" or "here's what you should do," it isn't routine. Use `/status client` or talk with the professor first.
- **Bad news.** Case closings, adverse rulings, and "we can't help" letters need thought, not a template. Flag them for the professor.
- **Anything to opposing counsel or a court.** Different audience, different skill (`/draft` or `/status court`).
