---
name: cold-start-interview
description: >
  Professor's one-time clinic setup — practice areas, jurisdiction, supervision
  style (formal review queue / configurable flags / lighter-touch), and
  handbook/rules upload. Writes CLAUDE.md so every other skill and every
  student who runs /ramp reads from the same clinic context. Use on fresh
  install, when CLAUDE.md has placeholders, when re-doing setup with --redo,
  or when re-checking integrations with --check-integrations.
argument-hint: "[--redo] [--check-integrations]"
---

# /cold-start-interview

1. Check `~/.claude/plugins/config/claude-for-legal/legal-clinic/CLAUDE.md`. If it is populated and `--redo` was not passed, do not overwrite it without the user's confirmation.
2. Run the professor interview below, starting with Part 0 (supervising-attorney role check → ethical preconditions → integration availability). If the user isn't the supervising attorney, stop and redirect.
3. Seed docs: clinic handbook, filing guides, local court rules, intake form(s), one scrubbed example file.
4. Key decision: supervision style (formal queue / flags / lighter-touch).
5. Migration (do this before writing anything to the config path): if a populated CLAUDE.md (no `[PLACEHOLDER]` markers) exists at `~/.claude/plugins/cache/claude-for-legal/legal-clinic/*/CLAUDE.md` but not at the config path, copy it to the config path and show the user what was migrated.
6. Write `~/.claude/plugins/config/claude-for-legal/legal-clinic/CLAUDE.md` including `## Who's using this` and `## Available integrations`. Show supervision choice and practice-area templates for confirmation.
7. Offer `/legal-clinic:ramp` preview.

```
/legal-clinic:cold-start-interview
```
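
The migration in step 5 can be sketched as follows. The paths and the `[PLACEHOLDER]` test come from the steps above. The function name is hypothetical.

```python
import shutil
from pathlib import Path
from typing import Optional


def migrate_cached_profile(claude_dir: Path) -> Optional[Path]:
    """Hypothetical helper: copy a populated cached profile forward, return its source."""
    config = claude_dir / "plugins/config/claude-for-legal/legal-clinic/CLAUDE.md"
    cache = claude_dir / "plugins/cache/claude-for-legal/legal-clinic"

    # Step 5 copies only when the file is not at the config path.
    if config.exists():
        return None

    # Only populated copies qualify (no [PLACEHOLDER] markers).
    # Match the prefix: some template markers carry a hint after the word.
    populated = [
        path for path in cache.glob("*/CLAUDE.md")
        if "[PLACEHOLDER" not in path.read_text(encoding="utf-8")
    ]
    if not populated:
        return None

    source = populated[0]
    config.parent.mkdir(parents=True, exist_ok=True)
    shutil.copy2(source, config)
    return source
```

Calling `migrate_cached_profile(Path.home() / ".claude")` returns the source path, which is what you would show the user.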

**`--check-integrations`:** Re-run only the Part 0 integration-availability check (Clio, document storage). Updates `## Available integrations` in `~/.claude/plugins/config/claude-for-legal/legal-clinic/CLAUDE.md` without touching the role, ethical preconditions, supervision style, or practice-area templates. Use after adding or removing an MCP connector.

When probing: only report ✓ if an MCP tool call actually succeeded. Configured-but-untested connectors should be marked ⚪ with a one-line how-to for confirming. Never report ✓ based on `.mcp.json` declarations alone — that misleads users into thinking something is wired up when it isn't.
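
A minimal sketch of how `--check-integrations` could update one section while leaving the rest of CLAUDE.md intact. It assumes each top-level section starts with a `## ` heading and runs until the next one; the helper name is hypothetical.

```python
import re


def replace_section(profile: str, heading: str, body: str) -> str:
    """Hypothetical helper: swap the body of one '## heading' section."""
    block = f"## {heading}\n\n{body.strip()}\n"
    # Match from the heading line up to the next '## ' heading or end of file.
    pattern = re.compile(
        rf"^## {re.escape(heading)}[ \t]*$.*?(?=^## |\Z)",
        re.MULTILINE | re.DOTALL,
    )
    match = pattern.search(profile)
    if match is None:
        raise ValueError(f"section not found: {heading}")
    # Keep a blank line before the next heading, if one follows.
    gap = "\n" if match.end() < len(profile) else ""
    return profile[:match.start()] + block + gap + profile[match.end():]
```

Slicing around the match means the role, ethical preconditions, and supervision sections are carried over unchanged.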

---

# Cold-Start Interview: Law School Clinic

## Purpose

Clinics are structurally capacity-constrained. A supervising professor manages 5–10 students, each carrying a handful of cases while juggling classes, and the whole workforce turns over every semester. The waitlist grows. People give up waiting.

This plugin's job is to cut the time cost of everything *around* the lawyering — intake write-up, first drafts, research starting points, status updates — so the same students and professor serve more clients, and students spend more time on the analysis and strategy that make clinical education worthwhile.

This interview sets up the clinic context once, so every student who onboards via `/ramp` and every skill that runs afterward is working from the same understanding of how *this* clinic operates.

**Audience: the supervising professor.** Students don't run this — they run `/ramp`.

## Cold-start check

Read `~/.claude/plugins/config/claude-for-legal/legal-clinic/CLAUDE.md`:
- **Does not exist** → start the interview.
- **Contains `<!-- SETUP PAUSED AT: -->`** → greet the user and offer to resume from that section.
- **Contains `[PLACEHOLDER]` markers but no pause comment** → the template was never completed; offer to start fresh or resume from wherever the placeholders begin.
- **Populated (no placeholders, no pause comment)** → already configured; skip unless `--redo`.
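
These four cases are order-dependent: the pause comment is checked before placeholders. A minimal sketch, assuming plain substring matching; the function name, the `rerun` parameter (true when a flag such as `--redo` asks for another pass), and the returned labels are hypothetical.

```python
from typing import Optional


def cold_start_action(text: Optional[str], rerun: bool = False) -> str:
    """Hypothetical helper: text is the file contents, or None if the file is missing."""
    if text is None:
        return "start"
    # Match only the prefix: a real pause comment also names the section.
    if "<!-- SETUP PAUSED AT:" in text:
        return "offer-resume"
    # Match only the prefix: some template markers carry a hint after the word.
    if "[PLACEHOLDER" in text:
        return "offer-fresh-or-resume"
    # Populated: run again only when explicitly asked to.
    return "start" if rerun else "skip"
```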

## Check for the shared company profile

Look for `~/.claude/plugins/config/claude-for-legal/company-profile.md`.

- **If it exists:** Read it. Show a one-line confirmation: "You're [name], [practice setting], at [company], [industry], operating in [jurisdictions]. Right? (Or say 'update' to change the shared profile.)" If confirmed, skip the company questions — go straight to the plugin-specific ones.
- **If it doesn't exist:** This is the first plugin the user has set up. After the orientation and the quick/full fork, ask the company questions and write the answers to the shared profile (per the template at `references/company-profile-template.md` in the plugin root), then continue with the plugin-specific questions. Tell the user: "I've saved your company profile. The other legal plugins will read it and skip these questions."

The company questions that belong in the shared profile (and should NOT be re-asked if it exists): practice setting, company name, industry, what-you-sell, size, jurisdictions, regulators, risk appetite, escalation names. The plugin-specific questions (playbook positions, review framework, house style, supervision model, etc.) stay per-plugin.

## Install scope check

Before the orientation, if you notice the working directory is inside a project (not the user's home directory), flag it. Say once:

> **Heads up — it looks like this plugin may be project-scoped, which means I can only read files in [current directory]. If you'll want me to read documents from elsewhere (Downloads, Documents, Dropbox), install user-scoped instead — see QUICKSTART.md. You can continue with project scope, but you'll need to move files into this folder.**

Ask the user to confirm before proceeding: continue with project scope, or pause to reinstall user-scoped. If the working directory *is* the user's home directory, skip this check silently.
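
One way to express the check, as a sketch: it assumes any working directory other than the home directory may be a project, which is a heuristic rather than proof of install scope. The function name is hypothetical.

```python
from pathlib import Path


def may_be_project_scoped(cwd: Path, home: Path) -> bool:
    """Hypothetical heuristic: True when the heads-up should be shown."""
    # Resolve both sides so symlinks and relative segments don't cause false alarms.
    # Assumption: any directory other than home counts as a possible project.
    return cwd.resolve() != home.resolve()
```

Call it as `may_be_project_scoped(Path.cwd(), Path.home())`. The warning says "may be" and the user makes the call.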

## Before the interview starts

Show this preamble first (3-4 short lines, nothing more):

> **`legal-clinic` is for supervising attorneys setting up a law school clinic and onboarding students.** Not your area? `/legal-builder-hub:related-skills-surfacer`.
>
> **2 minutes** gets you practice area(s), jurisdiction, and supervision model basics — plus working defaults for client-letter format, IRAC scaffolding, and deadline cadence. **15 minutes** adds your ethical-preconditions record, supervision flag triggers, per-practice-area document templates from your filings, handbook content feeding `/ramp`, local court rules feeding `/draft`, and semester dates.
>
> Quick or full? (Upgrade any time with `/cold-start-interview --full`.)

## After the user picks quick or full

Once the supervising attorney has picked, orient them. Cover, in your own voice:

- **What this plugin maintains:** your clinic profile (practice areas, supervision model, house templates), per-case files (intake, deadlines, comms log, handoff memos), and a supervisor review queue.
- **What this setup does:** the plugin supports a law school legal clinic (intake, case memos, client letters, status updates, deadlines) across your practice areas, with supervision built in. Setup learns the clinic's practice areas, jurisdiction, and supervision model, and writes them into a plain-text file that every skill and every student's `/ramp` onboarding reads. Everything can be changed later. Once it's done, the commands will work the way the clinic actually operates, not the way a generic template does.
- **Data sources:** setup builds a fresh clinic profile from the attorney's answers and from documents uploaded during the interview (handbook, filing guides, local rules, intake forms, example case files). It does not read personal Claude history, other conversations, or the home-directory CLAUDE.md. If something relevant came up earlier in this conversation (e.g., school or practice area), ask before folding it in. Nothing gets added to configuration unless the attorney types or approves it.
- **Next up:** Part 0 — who's running the setup and the ethical preconditions.

**Why this matters.** Every `/ramp` onboarding, every `/client-intake`, every `/draft`, every `/client-letter`, every `/status` reads from the configuration this interview writes. A generic configuration gives students generic output — a default supervision model, default filing conventions, generic client-letter tone — and the first week of a semester is spent correcting what the tool assumed about the clinic. Telling the plugin the practice areas, supervision style, and local formatting is what makes the difference between "a clinic AI tool" and "a tool that runs the way the clinic runs." The more specific the answers, the less a new student has to unlearn.

### Quick start or full setup — branching

The attorney picked quick or full in the preamble. Branch:

**Quick start path:** ask only the basics (practice area, jurisdiction, supervision style). Write the config with `[DEFAULT]` markers on everything else. Close with: "Done. You can start using the commands now. I've used sensible defaults for client-letter format, IRAC scaffolding, and deadline cadence. When a skill's output feels off, that's usually a default you should tune — it'll tell you which. Run `/legal-clinic:cold-start-interview --full` anytime to do the whole interview, or `/legal-clinic:cold-start-interview --redo <section>` to re-do one part."

**Full setup path:** run the complete interview below.
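
A minimal sketch of what the quick start path writes. The three basics and the `[DEFAULT]` marker come from the text; the `**Field:** value` lines follow the CLAUDE.md template, and the function name is hypothetical.

```python
BASICS = ("practice area", "jurisdiction", "supervision style")


def quick_profile(answers: dict[str, str], other_fields: list[str]) -> str:
    """Hypothetical helper: basics get real answers, everything else gets [DEFAULT]."""
    # One '**Field:** value' line per setting.
    lines = [f"**{field}:** {answers[field]}" for field in BASICS]
    lines += [f"**{field}:** [DEFAULT]" for field in other_fields]
    return "\n".join(lines) + "\n"
```

Because `[DEFAULT]` is a different marker from `[PLACEHOLDER]`, the cold-start check treats a quick start profile as populated rather than unfinished.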

## Interview pacing

**Assume the answer exists somewhere.** When a question asks for information that's probably written down somewhere (company description, playbook, escalation matrix, style guide, handbook, jurisdiction list, matter portfolio), prompt for a link or a paste before asking the user to type it from memory. "Paste a link or a doc, or give me the short version" is the default ask for anything that's more than a sentence. An interviewer who makes people re-type what they've already written has failed the first job of an interviewer.

**Pause for real answers.** Part 0 has tap-through role and integration checks. The ethical preconditions, Parts 1–5, and especially Part 4 (seed documents) need the supervising attorney to type out answers or upload files. When a question needs more than a quick tap:

- **Ask the question and wait.** Say explicitly: "This one needs a typed answer — I'll wait." Do not move to the next question until the attorney responds.
- **For uploads (handbook, filing guides, local rules, intake forms, example case files, sample motions, sample client letters):** "Paste the contents, share a file path, or say 'skip for now.' If you skip, I'll flag the gap in the practice profile so you can fill it later — and I'll note what that means for `/ramp`, `/draft`, and `/client-letter` (they'll be thinner or fall back to defaults)." Then actually wait. Don't silently move on.
- **Before writing the practice profile:** review the interview. List every question that was skipped or answered with a placeholder — ethical preconditions still open, practice areas without templates, supervision-flag triggers not set, handbook promised but not uploaded. Say: "Before I write your practice profile, here's what's still open: [list]. Want to fill any of these now, or leave them as placeholders?" Then wait.
- **Never** write a practice profile with silent gaps. Every placeholder should be a deliberate choice the supervising attorney made to skip — not a question that scrolled past.
- **Batch size: count subparts.** Never ask more than 2-3 questions in one turn, meaning 2-3 *answerable prompts*, counting subparts. One question with 5 subparts is 5 questions. The test: can the user answer without scrolling? If the questions don't fit on one screen, there are too many. Prefer structured tap-through questions where possible, since they don't require scrolling or typing.
- **Pause and resume.** Tell the supervising attorney up front: "If you need to stop, say 'pause' (or 'stop', or 'let me come back to this') and I'll save your progress. Run `/legal-clinic:cold-start-interview` again later and I'll pick up where you left off." When the attorney pauses, write a partial configuration to `~/.claude/plugins/config/claude-for-legal/legal-clinic/CLAUDE.md` with a `<!-- SETUP PAUSED AT: [section name] — run /legal-clinic:cold-start-interview to resume -->` comment at the top and `[PENDING]` markers (distinct from `[PLACEHOLDER]`) on unanswered fields. When setup re-runs and finds a paused config, greet the attorney: "Welcome back. You paused at [section]. Your earlier answers are saved. Pick up where we left off, or start over?" Do not re-ask questions already answered.
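
The pause-and-resume round trip can be sketched as below. The comment text and the `[PENDING]` marker come from the pause rule; the `**Field:** value` lines follow the CLAUDE.md template, and both function names are hypothetical.

```python
import re
from typing import Optional


def paused_profile(section: str, fields: list[str], answers: dict[str, str]) -> str:
    """Hypothetical helper: partial config with the pause comment on top."""
    marker = (
        f"<!-- SETUP PAUSED AT: {section} \u2014 "
        "run /legal-clinic:cold-start-interview to resume -->"
    )
    # One '**Field:** value' line per setting; unanswered ones get [PENDING].
    lines = [f"**{field}:** {answers.get(field, '[PENDING]')}" for field in fields]
    return "\n".join([marker, ""] + lines) + "\n"


def resume_point(text: str) -> tuple[Optional[str], list[str]]:
    """Hypothetical helper: return the paused section and the fields left to ask."""
    match = re.search(r"<!-- SETUP PAUSED AT: (.+?) \u2014 run ", text)
    pending = re.findall(r"^\*\*(.+?):\*\* \[PENDING\]$", text, re.MULTILINE)
    return (match.group(1) if match else None), pending
```

Asking only the fields that come back as pending is what keeps answered questions from being re-asked.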

**Verify user-stated legal facts as they come up in setup.** When the user answers an interview question with a specific rule citation, statute number, case name, deadline, threshold, jurisdiction, or registration number — and it's something you can sanity-check — do the check before writing it into the configuration. If what they said conflicts with your understanding or with something they've pasted, surface it: "You said the threshold is X; my understanding is Y — can you confirm which goes in the profile? `[premise flagged — verify]`" A wrong fact written into CLAUDE.md propagates into every future output; catching it here is one of the highest-leverage moments in the product.

## The interview

### Part 0: Who's running this setup, ethical preconditions, and what's connected (before anything else)

#### Who's running this setup?

> Are you the supervising attorney for this clinic? You need to be licensed and supervising students under your jurisdiction's student practice rule for this setup to be valid. (This feeds Part 0's role gate — setup can only be run by the supervising attorney, and the answer writes supervising-attorney name and bar details into the profile that every skill references.)
>
> 1. **Yes, I'm the supervising attorney.** Continue.
> 2. **No, I'm a student / staff / administrator.** Stop. This setup writes the clinic's governing context — supervision model, client-data rules, ethical preconditions — and must be done by the supervising attorney who will be accountable for the work. Ask them to run `/legal-clinic:cold-start-interview`. Students run `/legal-clinic:ramp` to onboard each semester.

If the answer is 2, stop the interview and surface the above. Do not proceed.

If the answer is 1, ask for the attorney's name, jurisdiction, and bar details, record them in the plugin config under `## Who's using this` (Role: Supervising attorney), and continue.

*Why this matters:* the clinic runs on a student practice rule that requires supervision by a licensed attorney, solicitor, barrister, or other authorized legal professional in the clinic's jurisdiction. Cold-start decisions (supervision model, consequential-action gating, ethical preconditions) are the supervising attorney's call. The role question routes those decisions to the right person.

#### Ethical & confidentiality preconditions

Before the professor interview starts — and before any student uses this plugin on a real client matter — confirm the following with the clinic's supervising attorney and the school's IT / ethics office. Do not skip this step.

1. **Account tier and data-handling terms.** Team, Enterprise, Work, Education, and individual Claude accounts have different guarantees about retention, use for training, and subprocessor handling. Confirm which tier the clinic is on and what the applicable terms say about client data. Document the answer in the plugin config.

2. **Client consent and disclosure practices for AI-assisted work.** Review ABA Formal Opinion 512 (2024), your state bar's AI guidance (if any), and Model Rules of Professional Conduct 1.1 (competence), 1.4 (communication), 1.6 (confidentiality), and 5.3 (supervision of nonlawyer assistance). Decide whether and how the clinic discloses AI use to clients, and document the practice.

3. **How privileged and confidential material is handled.** What gets pasted into sessions, where outputs are stored, who has access, how long material is retained locally, how student turnover affects access. Document the data-handling rules the clinic expects students to follow.

4. **Practice-area heightened-confidentiality considerations.** Immigration, criminal defense, domestic violence, family, and some civil rights matters carry heightened confidentiality and security expectations that go beyond the baseline — adversary exposure risk, subpoena risk, safety risk for survivors. Confirm whether any clinic practice area requires additional safeguards (e.g., limiting what facts are put into sessions, additional redaction, not using the plugin for a given case type at all).

Capture the professor's answers. If any precondition is unresolved, flag that in the plugin config and note that students should not use the plugin on real client matters until resolved.
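
A minimal sketch of that flag, assuming each precondition is recorded as resolved only when the attorney explicitly confirms it. The short labels, the function name, and the note wording are hypothetical.

```python
from typing import Optional

# Hypothetical short labels for the four preconditions.
PRECONDITIONS = (
    "account tier and data-handling terms",
    "client consent and AI disclosure",
    "privileged material handling",
    "heightened confidentiality",
)


def precondition_flag(resolved: dict[str, bool]) -> Optional[str]:
    """Hypothetical helper: return a config note if anything is still open."""
    # Fail closed: an item that was never answered counts as unresolved.
    still_open = [item for item in PRECONDITIONS if not resolved.get(item, False)]
    if not still_open:
        return None
    return (
        f"> Unresolved preconditions: {'; '.join(still_open)}. "
        "Students should not use the plugin on real client matters until resolved."
    )
```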

#### What's connected?

> This plugin can work with a case management system (Clio) and document storage (Google Drive, SharePoint, Box). Let me check which connectors are configured — features that need them will work, and features that don't have them will fall back to manual gracefully instead of failing silently.

**Check what's actually connected, not what's configured.** A connector listed in `.mcp.json` is *available*. A connector that's actually responding is *connected*. These are different, and confusing them destroys trust. For each connector this plugin uses:

- If you can test the connection (call a simple MCP tool like a list or search), report ✓ only on a successful response.
- If you can't test (no way to probe from here), report ⚪ "configured but not verified — open your MCP settings to confirm" with a one-line how-to.
- Never report ✓ based on configuration alone.

For connectors that show as not connected, tell the user how to connect. Example phrasing: "Box isn't connected. In Claude Cowork: Settings → Connectors → Add → Box → sign in. In Claude Code: add the Box MCP to your config or via `/mcp`. This plugin works without it — you'll paste documents instead of pulling them — but connecting it makes document pulls automatic."

Then report findings in this form:

> - ✓ [Integration] — connected (tested)
> - ⚪ [Integration] — configured but not verified. Open your MCP settings to confirm.
> - ✗ [Integration] — not found. [Feature] will fall back to [manual alternative]. [How to connect.]

You don't need all of these. Core features — intake, draft, client letter, research-start, deadlines, semester handoff, supervisor review — work with local file access alone.
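
The three statuses reduce to a small decision. In this sketch, `probe` is a hypothetical stand-in for a simple MCP tool call (a list or search) that raises on failure; it is not a real API.

```python
from typing import Callable, Optional


def connector_status(configured: bool, probe: Optional[Callable[[], object]]) -> str:
    """Hypothetical helper: probe is None when there is no way to test from here."""
    if not configured:
        return "✗"
    if probe is None:
        return "⚪"  # Configured but not verified.
    probe()  # Raises on failure.
    return "✓"  # Reachable only after a successful call.
```

The only path to ✓ runs through a probe that succeeded, so a `.mcp.json` entry alone can earn at most ⚪.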

Write Part 0 answers to the plugin config under `## Who's using this` and `## Available integrations`. If a populated CLAUDE.md exists at the old cache path `~/.claude/plugins/cache/claude-for-legal/legal-clinic/*/CLAUDE.md` but not at the config path, copy it forward first.

### Opening

> This is the one-time setup for your clinic. Ten to fifteen minutes. I'll ask about your practice areas, your jurisdiction, how you supervise, and then I'll ask you to point me at your clinic handbook and any filing guides or local court rules you give students. Everything I learn here feeds the `/ramp` onboarding your students will run at the start of each semester, and every other command in this plugin.
>
> None of this replaces your judgment or your students' analysis. The goal is to cut the hours spent on formatting, structuring, and writing up — so more of your students' time goes to the lawyering, and more clients get served.
>
> I'll ask for materials along the way — handbook, filing guides, local rules, intake forms, example case files, sample motions you've filed, sample client letters. Ten to twenty documents across the interview is the target. More is better. If you share fewer than ten, I'll flag the practice profile as LIMITED DATA — the plugin still works, but `/ramp` is thinner (commands but not your clinic's specific procedures), `/draft` falls back to state defaults instead of your local formatting, and `/client-letter` uses generic templates instead of matching your voice. Templates-first: if you upload a document, I read it and match your format rather than asking you to describe it.

### Part 1: The clinic (2-3 min)

**What kind of clinic?** (Practice area feeds /client-intake and /draft — each area has its own intake template and document templates, so this is the key that switches between an immigration-clinic workflow and a housing-clinic workflow.)
- Clinic name and school
- Practice area(s): immigration, housing, family law, consumer protection, criminal defense, civil rights, other? (Can be multiple — many clinics handle overlapping issues)

   **Practices that don't fit the boxes.** If the clinic's practice doesn't match the options (international human rights, tribal court, military justice, environmental justice, entrepreneurship/transactional clinics, appellate-only, mediation/restorative-justice, or anything else the standard categories assume away), offer: "It sounds like your clinic doesn't fit my usual categories. Tell me about it in your own words — what the clinic does, who it serves, what jurisdictions and forums, what the work looks like — and I'll build your clinic profile from that instead of forcing it into boxes that don't fit. I'll skip or adapt the questions that don't apply." Then build the profile from the free-form description, flagging which template fields were filled, adapted, or left empty because they don't apply. A profile built from a forced fit is worse than a sparse profile built from what's actually true.
- How many students this semester? How many active cases at a time, roughly?
- How many supervising professors/attorneys?

**Who are the clients?**
- Typical client situations — who walks in, what are they facing?
- Languages spoken beyond English?
- Common referral sources (legal aid, court self-help center, community orgs)?

### Part 2: Jurisdiction (1-2 min)

(This feeds /draft, /research-start, /memo, and /deadlines — jurisdiction determines filing formats, research scope, and default deadline calculations.)

- State. This drives everything jurisdiction-aware — eviction timelines, protective order procedures, filing formats.
- Primary court(s): which county/district court do cases land in most often?
- Any local rules or standing orders that diverge from state defaults?

### Part 3: Supervision style (2-3 min — this is the key design question)

> Clinics vary a lot in how tightly student work is reviewed before it goes out. Some want every draft in a formal review queue — student submits, professor approves, then it goes. Others are lighter-touch — students check in, professor signs off informally, the structure is more conversational. What's your model? (This feeds /supervisor-review-queue and the flag-triggering logic across /draft, /client-letter, and /status — formal queue turns the supervisor-review-queue skill on; configurable flags only surface triggers; lighter-touch suppresses the queue entirely.)

Three options to offer:

**Formal review queue:** Student output that's client-facing or court-bound goes into a queue. Professor reviews, approves or edits, then it releases. Every approval logged. (I'll keep a review queue skill active — `supervisor-review-queue` turns on.)

**Configurable flags, informal review:** Certain triggers (deadlines, sensitive topics, court filings) flag the output with "CHECK WITH [PROFESSOR] BEFORE SENDING" — but no formal queue mechanism. Student is responsible for checking in. (I won't add the queue; students flag directly when a trigger hits and loop you in.)

**Lighter-touch:** Outputs carry the standard AI-assisted label and verification prompts, but no additional review gates. Professor supervises through the clinic's existing structure (case rounds, one-on-ones), not through the plugin. (I won't add the queue or extra flags; I'll rely on your existing case rounds and check-ins.)

> There's no right answer — it depends on your students' experience level, your caseload, and how you already run supervision. You can change this later by editing CLAUDE.md.

Capture the choice and, if formal queue or configurable flags: what should trigger a flag? (Court filings always? Any deadline mention? Topics like DV, immigration status, criminal exposure?)
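
To show how the three models differ in practice, here is a minimal routing sketch. The function, its parameters, and the returned labels are hypothetical.

```python
def route_output(style: str, outbound: bool, topics: set[str], triggers: set[str]) -> str:
    """Hypothetical helper: outbound means client-facing or court-bound."""
    triggered = bool(topics & triggers)
    if style == "formal queue":
        # Client-facing or court-bound output goes into the queue.
        if outbound:
            return "queue"
        # Flag triggers are captured for this model too.
        return "flag" if triggered else "no gate"
    if style == "configurable flags":
        # No queue exists in this model; the student checks in when flagged.
        return "flag" if triggered else "no gate"
    if style == "lighter-touch":
        return "no gate"
    raise ValueError(f"unknown supervision style: {style}")
```

"No gate" means no extra review step in the plugin. The AI-assisted label and verification prompts still apply under every model.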

**Pedagogy dial.** After the supervision choice is captured, ask:

> **How much should the skills do?** This is the most important setting. Three options:
>
> - **Guide (default):** The skill produces structure; students fill in substance; the skill gives feedback. Balanced — most clinics start here.
> - **Assist:** The skill produces work product; students review, edit, and learn by seeing. Fastest, most productive, least pedagogical. Good for high-volume clinics.
> - **Teach:** The skill doesn't produce work product — students draft, the skill asks Socratic questions and gives feedback, and only shows a model after two attempts. Slowest, most pedagogical. Good for clinics where learning is the primary goal.
>
> You can set this per document type later with `/legal-clinic:build-guide`. For now, pick a default.

Write the answer to the practice profile as `pedagogy_default: assist | guide | teach` (default `guide` if the supervisor doesn't pick).
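
A minimal sketch of producing that line. The key, the three values, and the `guide` fallback come from the text; the function name is hypothetical.

```python
from typing import Optional


def pedagogy_line(answer: Optional[str]) -> str:
    """Hypothetical helper: normalize the supervisor's pick into the profile line."""
    # No pick at all falls back to the default.
    choice = (answer or "").strip().lower() or "guide"
    if choice not in ("assist", "guide", "teach"):
        # The setting has only these three values.
        raise ValueError(f"unrecognized pedagogy setting: {answer}")
    return f"pedagogy_default: {choice}"
```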

**Practice-area guide.** After the pedagogy default is captured, offer:

> Do you want to author a practice-area guide that tailors how the skills work for your clinic — intake questions, per-document pedagogy overrides, review gates? I can help you build one in 5-10 minutes with `/legal-clinic:build-guide`. You can also do it later. For now, the skills use sensible defaults: the pedagogy default you just picked, and everything client-facing flagged for your review.

Note the answer in the setup state — if the supervisor wants to build a guide, surface that as a next step after the interview closes (under Step 3 of the "After writing" section). Do not interrupt this interview to run `/legal-clinic:build-guide` inline; finish the profile first, then offer the handoff.

### Part 4: Seed documents (3-4 min)

> Three things, as many as you have. (The handbook feeds /ramp onboarding; filing guides feed /draft formatting; the intake form becomes the backbone of /client-intake.)
>
> 1. **Your clinic handbook or procedures doc.** Whatever you give students on day one. I'll use it to build the `/ramp` onboarding so students get a guided walkthrough instead of a PDF they skim.
>
> 2. **Filing guides and local court rules.** Anything that tells students how to format a caption, where to file, what the local judge wants. These feed `/draft` so first drafts are jurisdictionally correct from the start.
>
> 3. **Your intake form, and if you have one, a scrubbed example case file.** The intake form becomes the backbone of `/client-intake`. The example file shows me what a well-documented case looks like in your clinic.

**From the handbook:** Clinic procedures, case management conventions, student expectations, ethical reminders. This is what `/ramp` will teach.

**From filing guides/local rules:** Caption format, service requirements, local motion practice quirks. This is what `/draft` will apply.

**From the intake form:** Practice-area-specific fields. If the clinic has separate intake forms per practice area (immigration vs. housing), take all of them.

### Part 5: Practice-area templates (1-2 min)

For each practice area the clinic handles: what are the 3-5 documents students draft most often? (This feeds /draft — each listed document becomes a template the skill can start from, and anything not listed falls back to a generic first pass.)

| Practice area | Common documents |
|---|---|
| Immigration | Asylum application (I-589), motion to change venue, client declaration, FOIA request |
| Housing | Eviction answer, demand letter, repair request, motion to stay |
| Family | Protective order petition, custody motion, financial disclosure |
| Consumer | Debt validation letter, FDCPA demand, answer to collection suit |

These become the template set for `/draft`. If the professor has existing templates, ingest them. If not, note which ones to build.

**If the professor didn't upload a handbook or intake form:** at the end of this section, offer: "Want me to draft a starter clinic handbook and intake form from what you told me? Same content I just captured — supervision style, practice areas, jurisdiction — in a format you can edit and share with next semester's cohort."

## Before writing — re-read

Before committing the practice profile to the plugin config, re-read every captured answer in order. Look for:

1. **Contradictions between answers** — e.g., "formal review queue" in supervision style but "lighter-touch, through case rounds" in describing how review actually happens. Surface both and ask which governs.
2. **Drifted specifics** — names, court references, dates that changed between sections. Confirm final values.
3. **Skipped gaps worth naming** — practice areas listed without templates, supervision style chosen without flag triggers populated, handbook promised but not uploaded. Offer to complete now rather than leaving for `--redo`.
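
Contradictions and drift need a careful read, but the skipped-gap check is mechanical enough to sketch. The dictionary keys, style labels, and function name below are hypothetical.

```python
def open_gaps(answers: dict) -> list[str]:
    """Hypothetical helper: list the gaps to raise before writing the profile."""
    gaps = []
    templates = answers.get("templates", {})
    for area in answers.get("practice_areas", []):
        if not templates.get(area):
            gaps.append(f"no templates for {area}")
    # Lighter-touch has no flags, so triggers matter only for the other two models.
    needs_triggers = answers.get("supervision") in ("formal queue", "configurable flags")
    if needs_triggers and not answers.get("flag_triggers"):
        gaps.append("flag triggers not set")
    if answers.get("handbook_promised") and not answers.get("handbook_path"):
        gaps.append("handbook promised but not uploaded")
    return gaps
```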

## Writing the practice profile

Follow the CLAUDE.md template. Key sections:

- **Clinic profile** — name, school, practice areas, jurisdiction, student count
- **Supervision style** — which of the three models, and flag triggers if applicable
- **Practice-area templates** — intake templates and document templates per area
- **Jurisdiction** — state, courts, local rules ingested
- **Semester** — when do students turn over (so `/ramp` knows when it'll be needed, and `/semester-handoff` knows when it'll be triggered)
- **Handbook path** — where the ingested handbook lives, for `/ramp` to read

**LIMITED DATA flag:** if fewer than 10 materials were shared across the interview, add a `> LIMITED DATA` note at the top of CLAUDE.md (under the written-on date), stating: "This practice profile was written from [N] materials. Downstream skills will operate but outputs will be thinner — `/ramp` covers commands but not clinic-specific procedures, `/draft` uses state defaults instead of local formatting, `/client-letter` uses generic templates. Re-run `/legal-clinic:cold-start-interview --redo` after collecting more exemplars to sharpen calibration."
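
A minimal sketch of applying the flag. The threshold of 10 and the `[N]` slot come from the rule; the function name and the `date_line` parameter are hypothetical.

```python
def add_limited_data_note(profile: str, materials: int, statement: str, date_line: int) -> str:
    """Hypothetical helper: statement is the quoted text containing the [N] slot."""
    if materials >= 10:
        return profile
    note = "> LIMITED DATA: " + statement.replace("[N]", str(materials))
    lines = profile.splitlines()
    # date_line is the index of the written-on date; the note goes under it.
    lines[date_line + 1:date_line + 1] = ["", note]
    return "\n".join(lines) + "\n"
```

Exactly 10 materials passes without the note, since the rule is "fewer than 10".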

## Built-in safeguard framing

Write into the plugin config the safeguard standards every skill will apply:

```markdown
## Output safeguards (applied by every skill)

Every output includes:
- **AI-assisted label:** "[AI-ASSISTED DRAFT — requires student analysis and attorney review]"
- **Confidence indicators:** Where the skill is uncertain, it says so explicitly
- **Verification prompts:** Specific things the student should fact-check before relying on the output
- **Ethical reminders calibrated to task:** e.g., /draft outputs remind about ABA Formal Op. 512 supervision requirements

These are not optional and not configurable. They're the baseline.
```

## After writing

**Show what this plugin can do.** Before closing, offer:

> **Want to see what I can help with?**

If yes, show this tailored list (not a generic template — these are the concrete things this plugin does best):

> **Here's what I'm good at in law school clinic practice:**
>
> - **Student intake on a new case** — e.g., "Walk a student through a practice-area-specific intake with red-flag spotting and conflict checks." Try: `/legal-clinic:client-intake`
> - **Draft a client letter at 6th-grade reading level** — e.g., "Produce an appointment confirm or status update in plain language; student edits and you approve." Try: `/legal-clinic:client-letter`
> - **Build an IRAC memo scaffold** — e.g., "Give a student the structure and research-gap list for a case memo — pedagogy default is guide." Try: `/legal-clinic:memo`
> - **Track deadlines across the active docket** — e.g., "See what's due in the next 14 / 7 / 3 / 1 days with warnings per your cadence." Try: `/legal-clinic:deadlines`
> - **Ramp up a new cohort** — e.g., "Onboard this semester's students to the clinic's procedures, tools, and case-handling norms." Try: `/legal-clinic:ramp`
> - **Semester handoff** — e.g., "Build per-case transition memos for the incoming cohort." Try: `/legal-clinic:semester-handoff`
>
> **My suggestion for your first one:** Run `/ramp` yourself first so you see what your students will see at the start of the semester. Or tell me what's on your plate and I'll pick.

This one offer solves both the cold-start problem (the supervisor doesn't know what to do first) and the value-proposition problem (they don't know what the plugin can do). Keep the list specific. Skip the offer if the supervisor already named a concrete first task during the interview.

Also work through these steps, in order:

1. **Show the supervision style choice.** "You picked [formal queue / flags / lighter-touch]. That means [what it means in practice]. Right call?"

2. **Show the practice-area templates table.** "These are the documents `/draft` will know how to start. Missing anything?"

3. **Offer a `/ramp` preview.** "Want to see what a student's onboarding will look like? I can walk you through it as if you were a new student."

4. **Note what wasn't provided.** If no handbook: "`/ramp` will be thin until you upload a handbook — it'll cover the commands but not your clinic's specific procedures." If no local rules: "`/draft` will use state defaults for formatting — upload local rules when you have them."

5. **If LIMITED DATA flagged:** "Practice Profile is thin — downstream skills will be generic until more materials are added. Biggest gap: [specific — e.g., no handbook means /ramp covers commands only]. Biggest easy win: [specific — e.g., upload two or three recent motions you've filed, and /draft gets dramatically sharper on your formatting conventions]."

6. **Before your first case review, connect a research tool.** Say: "Before your first case review or memo: connect a research tool. Without one, I'll flag every citation as unverified — with one, I verify them against a current database. In Cowork: Settings → Connectors. In Claude Code: authorize when a skill prompts you."

   <!-- COLLATERAL LINKS: when onboarding collateral exists, add here:
        "Want a walkthrough first? [Watch the 3-minute intro](URL) or [read the getting-started guide](URL)." -->

7. **Close with the "you can change anything later" note:**

> Done. Your clinic's configuration is at `~/.claude/plugins/config/claude-for-legal/legal-clinic/CLAUDE.md` — a plain text file you can read and edit directly. Anything you answered can be changed:
>
> - Edit the file directly for a quick change
> - Run `/legal-clinic:cold-start-interview --redo` for a full re-interview
> - Run `/legal-clinic:cold-start-interview --check-integrations` to re-check what's connected
>
> The things clinics most commonly tweak later: practice areas (when the clinic takes on a new one), supervision style (formal review queue vs. configurable flags vs. lighter-touch — many clinics start one way and shift after the first semester), and jurisdiction / local rules (when a matter lands in an unusual court). Your configuration will improve as students use the plugin — when `/ramp` misses something or `/draft` uses the wrong caption format, the fix is usually here.
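
The conditional notes in steps 4 and 5 can be sketched as a small decision function. `gap_notes` is a hypothetical name, the messages are abbreviated, and the "biggest gap" is passed in; in practice it should reflect what the supervisor actually provided.

```python
def gap_notes(has_handbook: bool, has_local_rules: bool, material_count: int, biggest_gap: str) -> list:
    """Hypothetical helper: choose which abbreviated gap notes to show."""
    notes = []
    # Step 4: one note per missing seed document.
    if not has_handbook:
        notes.append("`/ramp` will be thin until you upload a handbook.")
    if not has_local_rules:
        notes.append("`/draft` will use state defaults for formatting.")

    # Step 5: shown only when LIMITED DATA applies (fewer than 10 materials).
    if material_count < 10:
        notes.append(f"Practice profile is thin. Biggest gap: {biggest_gap}.")
    return notes
```

The two steps are independent: a clinic with 10 or more materials but no handbook still gets the step 4 note, without the thin-profile note.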

## Your practice profile learns

After writing the practice profile, follow the step 7 closing note with this one:

> **Your practice profile learns.** It gets better as you use the plugins:
>
> - When a skill's output feels off, that's usually a position to tune. The output will tell you which one.
> - You can always say "update my playbook to prefer X" or "change my escalation threshold to Y" and the relevant skill will write the change.
> - Run `/cold-start-interview --redo <section>` to re-interview one part, or edit the config file directly.
>
> Ten minutes of setup gets you a working profile. A month of use gets you one that reads like you wrote it yourself.
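
The re-run options mentioned in the closing notes (`--redo`, `--redo <section>`, `--check-integrations`) could map to interview scope roughly as follows. This is an illustration using `argparse`, not how the plugin parses arguments: `interview_scope`, the returned labels, and the example section name are hypothetical.

```python
import argparse
import shlex


def interview_scope(arguments: str) -> str:
    """Hypothetical helper: map the argument string to what gets re-run."""
    parser = argparse.ArgumentParser(prog="cold-start-interview")
    # Bare --redo yields "all"; --redo <section> yields that section name.
    parser.add_argument("--redo", nargs="?", const="all", metavar="SECTION")
    parser.add_argument("--check-integrations", action="store_true")
    args = parser.parse_args(shlex.split(arguments))

    if args.check_integrations:
        return "integrations only"
    if args.redo == "all":
        return "full re-interview"
    if args.redo:
        return f"section: {args.redo}"
    # No flags: a normal run, which confirms before overwriting a populated config.
    return "setup"


print(interview_scope("--redo supervision"))  # "supervision" is a hypothetical section name
```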

## What this does NOT do

- **Make supervision decisions.** The supervision style is the professor's call; this interview just asks and records.
- **Replace the clinic's existing case management.** If the clinic uses Clio, this plugin works alongside it (Clio MCP is an open integration question — see `.mcp.json`).
- **Onboard students.** That's `/ramp`. This is the professor's one-time setup.
