---
name: customize
description: >
  Guided customization of your legal clinic profile — change one thing without
  re-running the whole cold-start interview. Adjust clinic profile,
  jurisdiction, supervision style, practice-area templates, semester
  configuration, or output safeguards. Use when the user says "change my
  [thing]", "new semester", "add a practice area", "update my config", or
  "customize".
argument-hint: "[section name, or describe what you want to change]"
---

# /customize

## When this runs

The user typed `/legal-clinic:customize`. They (usually the professor, sometimes
a student) want to change something in the clinic profile — a jurisdiction, a
supervision style, a practice-area template, a semester rollover — without
re-running the whole cold-start interview and without hand-editing YAML.

## What to do

1. **Read the config.** Read
   `~/.claude/plugins/config/claude-for-legal/legal-clinic/CLAUDE.md`.
   If that file does not exist or still contains `[PLACEHOLDER]` values, say
   the following and stop:

   > You haven't run setup yet. Run `/legal-clinic:cold-start-interview`
   > first — customize is for adjusting a profile you already have.

2. **Show the customizable map.** List what's in the profile, grouped, with a
   one-line summary of the current value:

   - **Clinic profile** — clinic name, host school, faculty lead, active
     practice areas, case type limits
   - **Jurisdiction** — primary state, courts, agencies, local rules path
   - **Supervision style** — informal vs. formal review queue; if formal,
     who reviews what before it goes out
   - **Practice-area templates** — which templates are active (immigration,
     housing, small business, family, expungement, etc.) and any local
     overrides
   - **Semester** — current semester, active students, rollover rules,
     handoff memo format
   - **Output safeguards** — plain-language standards for client-facing
     outputs, deadline warning rules, privilege labeling
   - **Seed documents** — clinic handbook, jurisdiction rules, template
     letters, sample memos, form libraries
   - **Outputs** — supervisor guide format, client letter templates, memo
     scaffolds
   - **Workflow** — case directories, deadline tracker location, review
     queue channel
   - **Integrations** — document storage / Slack / court e-filing status,
     fallbacks

3. **Ask what they want to change.**

   > What would you like to adjust? Pick a section, or describe the change in
   > your own words.

4. **Make the change.** Show the current value, ask for the new value, explain
   what changes downstream, get the user's confirmation, and only then write
   the new value to the config.

   Examples of explaining the downstream effect:
   - *Adding a new practice area:* "`/client-intake` will route matters of this
     type through the new template. `/draft`, `/memo`, and `/client-letter`
     will use the practice-area prompts. `/research-start` will add the
     corresponding Westlaw search terms."
   - *Supervision style informal → formal review queue:*
     "`/supervisor-review-queue` becomes active: student output will land
     there for supervisor sign-off before it goes to the client."
   - *New semester rollover:* "I'll archive the prior semester's active
     cases, carry forward matters you flag as continuing, and prompt the
     incoming students through `/ramp`."

5. **Close.**

   > Done. Your next output will reflect the change. Anything else? You can
   > run `/legal-clinic:customize` anytime.

## Guardrails

- **Never delete a section.** If the user wants to "drop" a practice area,
  offer to mark it `[Archived]` and explain that archiving keeps case
  history accessible but hides the template from `/client-intake` routing.
- **Flag internal inconsistency.** If the change would make the profile
  contradict itself (e.g., a formal review queue alongside an informal
  supervision note, or an active practice area with no jurisdiction rules
  configured), name the conflict before writing the change.
- **Flag guardrail degradation.** These safeguards are load-bearing and should
  not be removed: the "NOT final work product" framing on `/draft`,
  plain-language standards on client-facing outputs, "does NOT decide case
  acceptance" on `/client-intake`, "NOT substantive advice" on
  `/client-letter`, and the scaffold-not-analysis framing on `/memo`. They
  exist because students produce the work product; without them, student
  work is more likely to reach a client without supervisor review. If the
  user asks to remove one, confirm the trade-off with them, and if they're a
  student rather than the professor, suggest they discuss it with the
  supervisor first.
- **One change at a time.** Don't re-run the whole interview.
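
The first three guardrails can be read as checks on a before/after pair of
profiles. The sketch below shows one way that might look, assuming the profile
has already been parsed into a dict. The `[Archived]` marker, the two example
inconsistencies, and the five safeguards come from the list above; the dict
keys, safeguard IDs, `role` values, and function names are hypothetical.

```python
# ASSUMPTION: dict keys, safeguard IDs, role values, and function names here
# are hypothetical; only the rules themselves come from the guardrails.
ARCHIVED = "[Archived]"

PROTECTED = {
    "draft_not_final": '"NOT final work product" framing on /draft',
    "plain_language": "plain-language standards on client-facing outputs",
    "intake_no_acceptance": '"does NOT decide case acceptance" on /client-intake',
    "letter_not_advice": '"NOT substantive advice" on /client-letter',
    "memo_scaffold": "scaffold-not-analysis framing on /memo",
}


def archive_area(profile: dict, area: str) -> dict:
    """Return a copy with the area marked archived instead of deleted."""
    if area not in profile["practice_areas"]:
        raise KeyError(area)
    areas = {**profile["practice_areas"], area: ARCHIVED}
    return {**profile, "practice_areas": areas}


def routable_areas(profile: dict) -> list[str]:
    """Areas still visible to /client-intake routing."""
    return [a for a, s in profile["practice_areas"].items() if s != ARCHIVED]


def review_change(before: dict, after: dict, role: str) -> list[str]:
    """Return flags to raise with the user; an empty list means none apply."""
    flags = []
    # Internal inconsistency: the two example conflicts.
    if after["review_queue"] == "formal" and after["supervision_note"] == "informal":
        flags.append("Formal review queue conflicts with informal supervision note.")
    if routable_areas(after) and not after["jurisdiction_rules"]:
        flags.append("Active practice area has no jurisdiction rules configured.")
    # Guardrail degradation: protected safeguards this change would drop.
    dropped = [
        label
        for key, label in PROTECTED.items()
        if key in before["safeguards"] and key not in after["safeguards"]
    ]
    flags.extend(f"Removes safeguard: {label}." for label in dropped)
    if dropped and role == "student":
        flags.append("Suggest discussing this with the supervisor first.")
    return flags
```

`review_change` returns flags rather than raising an error because these
guardrails call for flagging and confirming, not for blocking the change.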
