---
name: deadlines
description: >
  Track case deadlines — add, cross-case rollup report, update, complete,
  close. Warns at configurable thresholds (default 14/7/3/1 days); overdue
  items stay flagged until resolved. The operational record for a clinic
  workload. Use when a student or supervisor needs to add a deadline,
  ask what's due this week, get a deadline report, or update a case deadline.
argument-hint: "[--add | --report (default) | --update [id] | --complete [id] | --close [id] | --horizon=N]"
---

# /deadlines

1. Load `~/.claude/plugins/config/claude-for-legal/legal-clinic/CLAUDE.md` → jurisdiction, practice areas, warning-day cadence.
2. Use the workflow below.
3. Route by flag:
   - `--add`: capture case, practice area, type, description, due date, source, owner. Check for duplicates first, then write to `~/.claude/plugins/config/claude-for-legal/legal-clinic/deadlines.yaml`.
   - `--report` (default): cross-case rollup — overdue, next 3d, next 7d, next 14d; by owner; by practice area; unassigned flags.
   - `--update [id]`: modify fields; log note with date.
   - `--complete [id]`: mark done; confirm with student that work is actually filed/submitted.
   - `--close [id]`: close-without-completing; require rationale in notes.
4. Confirm any write before committing.
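
The routing step above can be sketched with Python's `argparse`. This is a minimal illustration, not how the plugin parses its arguments: the flag names come from the argument hint, while the `parse_mode` helper, the 14-day default horizon, and treating `[id]` as required are assumptions.

```python
import argparse


def parse_mode(argv):
    """Hypothetical helper: return (mode, deadline_id, horizon_days)."""
    parser = argparse.ArgumentParser(prog="/deadlines")

    # Only one mode flag may be given per invocation.
    modes = parser.add_mutually_exclusive_group()
    modes.add_argument("--add", action="store_true")
    modes.add_argument("--report", action="store_true")
    # Assumption: these three modes always require an id.
    for name in ("--update", "--complete", "--close"):
        modes.add_argument(name, metavar="ID")

    # Assumption: the default horizon matches the report's 14-day window.
    parser.add_argument("--horizon", type=int, default=14)
    args = parser.parse_args(argv)

    if args.add:
        return "add", None, args.horizon
    for mode in ("update", "complete", "close"):
        deadline_id = getattr(args, mode)
        if deadline_id is not None:
            return mode, deadline_id, args.horizon
    # No mode flag, or an explicit --report, falls through to the report.
    return "report", None, args.horizon
```

With no arguments, `parse_mode([])` returns `("report", None, 14)`, which matches the report-by-default rule.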

---

# Deadlines

## Purpose

A clinic's biggest operational risk is a missed deadline. Students carry multiple cases, work part-time, and turn over every semester. Deadlines that live only in individual students' heads get dropped at handoff, forgotten during finals week, or missed when a student unexpectedly withdraws from the clinic. This skill is the central operational record.

The supervising attorney is on the hook if a deadline is missed. The skill is calibrated to those stakes: warnings fire early, overdue items stay visible until explicitly resolved, and handoffs (via `/semester-handoff`) carry the deadline list forward to the next student.

## Load context

- `~/.claude/plugins/config/claude-for-legal/legal-clinic/CLAUDE.md` → jurisdiction, practice areas, deadline warning days (default 14/7/3/1), supervising attorneys
- `~/.claude/plugins/config/claude-for-legal/legal-clinic/deadlines.yaml` — the ledger

**Jurisdiction assumption.** Deadline calculations and warning thresholds assume the jurisdiction set in CLAUDE.md. Deadlines, tolling rules, computation-of-time rules, and local court practices vary materially by jurisdiction and by specific court. If a matter involves a different state, a specific court's local rules, or a federal vs. state forum question, confirm the deadline against the governing rule with your supervisor before relying on it.

## Modes

Flag: `--add | --report | --update | --complete | --close` (default: `--report`). `--horizon=N` expands the report's detail to the next N days.

### `--add` — log a new deadline

**Inputs:**
- Case ID + name (which case)
- Practice area
- Type (filing / hearing / statute-of-limitations / discovery / cure-period / response / notice / other)
- Description — one line of what's due
- Due date (and time + timezone if applicable)
- Source — where the deadline came from (court order served 2026-04-20, statute 8 USC § 1229a, cure period in contract §7)
- Owner student — the student responsible

The skill generates an `id` slug automatically: `[case]-[short-desc]-[YYYY-MM]`.
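
A minimal sketch of that slug pattern. The helper names and the sample case are hypothetical.

```python
import re
from datetime import date


def slugify(text):
    """Lowercase text and collapse non-alphanumeric runs into single hyphens."""
    return re.sub(r"[^a-z0-9]+", "-", text.lower()).strip("-")


def make_deadline_id(case, short_desc, month):
    """Build [case]-[short-desc]-[YYYY-MM] from the date passed in as month."""
    return f"{slugify(case)}-{slugify(short_desc)}-{month:%Y-%m}"


# Hypothetical case and description, for illustration only.
example_id = make_deadline_id("Case 042", "Answer due", date(2026, 5, 11))
print(example_id)  # case-042-answer-due-2026-05
```

Two entries with the same case, description, and month would produce the same slug, so the id alone is not a substitute for the duplicate check.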

**Extraction from other skills:** when `/client-intake`, `/draft`, or `/status` surfaces a deadline in its output, it should hand off to this skill with pre-populated fields. The student confirms the fields before the entry is added.

**Pre-add check:** if a deadline with the same case_id + type + due_date already exists, flag as likely duplicate and ask before adding.
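
One way to express that check, assuming the ledger has been loaded as a list of dicts and the due date is stored under `due`. The function name and sample entries are hypothetical.

```python
from datetime import date

# Assumption: the due date lives in a field named "due".
DUPLICATE_KEY = ("case_id", "type", "due")


def find_likely_duplicates(ledger, candidate):
    """Return ids of existing entries that match the candidate on all key fields."""
    return [
        entry["id"]
        for entry in ledger
        if all(entry.get(field) == candidate.get(field) for field in DUPLICATE_KEY)
    ]


# Hypothetical ledger contents.
ledger = [
    {"id": "c42-answer-2026-05", "case_id": "c42", "type": "response", "due": date(2026, 5, 11)},
    {"id": "c42-hearing-2026-05", "case_id": "c42", "type": "hearing", "due": date(2026, 5, 11)},
]
candidate = {"case_id": "c42", "type": "response", "due": date(2026, 5, 11)}
matches = find_likely_duplicates(ledger, candidate)
print(matches)  # ['c42-answer-2026-05']
```

A non-empty result is a prompt to ask the student, not a reason to reject the entry.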

**Plausibility sanity band.** After the student enters a due date, do NOT compute or verify it. Instead, apply a rough plausibility check against typical ranges for the filing type, and warn the student if the date falls far outside the range. This is scaffolding to catch gross errors in the student's own math, not an alternative to computing against the rule.

**Bands are jurisdiction-keyed.** Load the band file for this clinic's jurisdiction from `references/plausibility-bands/{state}.md`, where `{state}` is the two-letter code from `~/.claude/plugins/config/claude-for-legal/legal-clinic/CLAUDE.md` → clinic jurisdiction. The federal bands always load alongside the state file. The legal-clinic plugin ships `references/plausibility-bands/CA.md` (fully populated) and `references/plausibility-bands/IL.md` (placeholder structure) as starting points.

**Hard stop at cold-start if the band file is missing.** If `references/plausibility-bands/{state}.md` does not exist for the clinic's jurisdiction, do NOT silently run without plausibility checks. At cold-start, tell the supervisor:

> "I don't have deadline plausibility checks for [state] — the sanity band for this clinic's jurisdiction isn't in the shipped reference files. I can still track deadlines (add, report, update, complete, close), but I cannot sanity-check them against typical ranges. Here's how to build the band file from your state's rules: copy `references/plausibility-bands/IL.md` as a template, fill in one row per deadline type your clinic sees most (typical range, triggering-event handling, computation-of-time rule, short cite), save at `references/plausibility-bands/{state}.md`, and re-run `/legal-clinic:deadlines`. Until then, every deadline I accept will carry `warnings: no-plausibility-band` and your review should treat dates as unchecked."

Do not fall back to the CA table for a non-CA clinic. Silent degradation, such as applying California ranges to an Illinois clinic's deadlines, is the failure this rule exists to prevent.
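
The file selection and the no-fallback rule can be sketched as follows. The `{state}.md` naming and the `no-plausibility-band` warning come from this skill; both helper functions are made for illustration.

```python
from pathlib import Path


def list_band_files(bands_dir):
    """Return the names of the markdown files in the bands directory."""
    return {path.name for path in Path(bands_dir).glob("*.md")}


def select_band_files(state, available):
    """Return (files_to_load, warnings) for a two-letter state code."""
    state_file = f"{state.upper()}.md"
    if state_file not in available:
        # Never substitute another state's table; mark entries as unchecked.
        return [], ["no-plausibility-band"]
    # The shipped CA.md and IL.md carry the federal bands as a section of the file.
    return [state_file], []


# A clinic whose state has no band file gets the warning, not CA.md.
print(select_band_files("TX", {"CA.md", "IL.md"}))  # ([], ['no-plausibility-band'])
```

This only tests whether the file exists. A placeholder file such as `IL.md` passes, but until it is filled in, every entry the skill accepts still carries `warnings: no-plausibility-band`.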

**Sanity check logic:**

1. Load the bands table for this clinic's jurisdiction from `references/plausibility-bands/{state}.md`, plus the federal bands, which always load.
2. After the student enters `due:`, compare it to the triggering-event date plus the typical range for that `type:`, if the loaded band file lists one.
3. If inside the range, write the entry. Say nothing — the band exists to catch errors, not to congratulate correct math.
4. If outside the range by a material margin, stop before writing and say:
   > The date you entered falls outside the typical range for [type] in [jurisdiction]. [Type] deadlines for [filing type] typically fall ~[range] after [triggering event]. Your entry: [date], which is [N] days from [triggering event]. Re-check your calculation against [cited rule from the band file] and the jurisdiction's computation-of-time rule. If your calculation is correct (local rule exception, atypical triggering event, tolling, waiver), confirm and I will add the entry as-is. Otherwise, recompute and re-run `/deadlines --add`.
5. If no band is known for this `type:` (unusual filing, non-standard deadline), do not sanity-check — write the entry and note in the `warnings:` field that no plausibility band applies.
6. If the band file for this jurisdiction is missing entirely, the hard stop above applies at cold-start. Once the supervisor has acknowledged the gap and proceeded, every entry is written with `warnings: no-plausibility-band`.

**The skill does not compute.** If the student enters `[VERIFY]` in the `due:` field because they haven't done the math yet, write the entry with `due: [VERIFY]` — the sanity band runs only when the student supplies a concrete date. The computation stays with the student and supervisor.
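
A minimal sketch of the sanity check, including the `[VERIFY]` case. It compares a date the student already computed against a range and never produces a due date. The skill gives no number for "material margin", so the margin is an argument. The `Band` type, the sample margin, and the sample range are for illustration; the numbers are not taken from any court rule.

```python
from dataclasses import dataclass
from datetime import date


@dataclass(frozen=True)
class Band:
    """Hypothetical band row: typical days from triggering event to due date."""
    min_days: int
    max_days: int


def check_plausibility(due, trigger, band, margin_days):
    """Return (action, warnings); action is "write" or "stop".

    margin_days stands in for "material margin" and is supplied by the caller.
    """
    if band is None:
        # No band for this type, or no band file for the jurisdiction.
        return "write", ["no-plausibility-band"]
    if due == "[VERIFY]":
        # No concrete date yet, so there is nothing to compare.
        return "write", []
    elapsed = (due - trigger).days
    if band.min_days - margin_days <= elapsed <= band.max_days + margin_days:
        return "write", []
    # Far outside the range: ask the student to recheck or confirm.
    return "stop", []


band = Band(min_days=20, max_days=35)  # Illustrative values only.
margin = 3  # Illustrative value only.
trigger = date(2026, 4, 20)
print(check_plausibility(date(2026, 5, 20), trigger, band, margin))  # ('write', [])
print(check_plausibility(date(2026, 8, 1), trigger, band, margin))   # ('stop', [])
```

A `"stop"` result pauses the write; if the student confirms the date, the entry is still added as-is.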

### `--report` (default) — cross-case rollup

Read `~/.claude/plugins/config/claude-for-legal/legal-clinic/deadlines.yaml`. Produce:

```markdown
# Deadline Report — [today]

**Active deadlines:** [N]
**Overdue:** [N] ⚠️
**Due this week (next 7 days):** [N]

---

## ⚠️ Overdue (flagged for immediate attention)

| ID | Case | Type | Due | Owner | Days overdue |
|---|---|---|---|---|---|

## 🔴 Due today / next 3 days

| ID | Case | Type | Due | Owner |
|---|---|---|---|---|

## 🟡 Due in 4-7 days

| ID | Case | Type | Due | Owner |
|---|---|---|---|---|

## 🟢 Due in 8-14 days

[list]

## Beyond 14 days

[count only — expand with `/deadlines --report --horizon=30` for details]

---

## By owner student (workload distribution)

| Student | Overdue | Next 7d | Next 14d | Total active |
|---|---|---|---|---|

## By practice area

[same table, grouped by area]

## Unassigned deadlines

[list — flag if any active deadline has no owner_student]
```
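
The report's sections boil down to bucketing active entries by days remaining. A sketch for active entries that have a concrete due date: the cutoffs and `owner_student` come from the template, while the bucket labels are the sketch's own.

```python
from collections import defaultdict
from datetime import date


def bucket_for(due, today):
    """Map a due date to the report section it belongs in."""
    days = (due - today).days
    if days < 0:
        return "overdue"
    if days <= 3:
        return "0-3d"
    if days <= 7:
        return "4-7d"
    if days <= 14:
        return "8-14d"
    return "beyond"


def rollup(active_entries, today):
    """Return ({bucket: [ids]}, [ids with no owner]) for active entries."""
    buckets, unassigned = defaultdict(list), []
    for entry in active_entries:
        buckets[bucket_for(entry["due"], today)].append(entry["id"])
        if not entry.get("owner_student"):
            unassigned.append(entry["id"])
    return dict(buckets), unassigned


# Hypothetical entries.
active_entries = [
    {"id": "a", "due": date(2026, 4, 30), "owner_student": "S1"},
    {"id": "b", "due": date(2026, 5, 6)},
]
print(rollup(active_entries, date(2026, 5, 1)))  # ({'overdue': ['a'], '4-7d': ['b']}, ['b'])
```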

### `--update` — modify an existing deadline

Common updates: due date changed (court continuance), owner changed (reassignment), notes added.

Every update adds a dated note to the entry itself, so its change history stays visible in the ledger.

### `--complete` — mark done

- Confirms with the student that the actual work is done and filed/submitted.
- Sets `status: completed`, `completed_date: [today]`.
- Drops the entry from active reports but keeps it in `deadlines.yaml`.

### `--close` — close without completing

Use for deadlines that no longer apply (case settled, motion withdrawn, client dropped the matter). Requires a `notes:` entry explaining why.

## Warning cadence

Thresholds come from the deadline warning days in `~/.claude/plugins/config/claude-for-legal/legal-clinic/CLAUDE.md`. Default: 14, 7, 3, and 1 days before the due date.

Warnings don't surface on their own, because this plugin has no scheduled or agent behavior. Instead, any time `/deadlines` is invoked (or `/status`, which routes to this skill for deadline checks), the report pulls forward anything that has reached a warning threshold.

If a deadline passes its due date without being completed or closed, it moves to `status: overdue` and appears in every report until explicitly resolved. Overdue deadlines do not auto-close.
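
A sketch of how an invocation might evaluate one unresolved entry (not completed or closed) against the cadence. The default thresholds and the `overdue` status come from this skill; the `evaluate` helper is for illustration.

```python
from datetime import date


def evaluate(entry, today, warning_days=(14, 7, 3, 1)):
    """Return (is overdue, tightest warning threshold reached, or None)."""
    due = entry["due"]
    if entry.get("status") == "overdue":
        return True, None  # Sticky: only an explicit action clears it.
    if not isinstance(due, date):
        return False, None  # e.g. due: [VERIFY], nothing to measure.
    days_left = (due - today).days
    if days_left < 0:
        return True, None
    reached = [days for days in warning_days if days_left <= days]
    return False, min(reached, default=None)


entry = {"due": date(2026, 5, 10)}  # Hypothetical entry.
print(evaluate(entry, date(2026, 5, 5)))   # (False, 7)
print(evaluate(entry, date(2026, 5, 11)))  # (True, None)
```

The comparison uses `<=` rather than `==` because warnings are only evaluated on invocation: if nobody runs the report exactly seven days out, the 7-day warning should still appear at five days out.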

## Integration

- **`/client-intake`:** when intake surfaces a time-sensitive date (eviction notice date, asylum filing deadline, hearing date), offer to run `/deadlines --add` with pre-populated fields.
- **`/draft`:** when a filing draft references a deadline (answer due, objection window), offer to add it.
- **`/status`:** the status skill reads `~/.claude/plugins/config/claude-for-legal/legal-clinic/deadlines.yaml` for the relevant case and includes upcoming deadlines in its output.
- **`/semester-handoff`:** reads `deadlines.yaml` to identify all active deadlines across departing students' cases; each handoff memo carries those deadlines forward.
- **`/supervisor-review-queue` (if formal review enabled):** deadlines near their cutoff get priority in the review queue.

## What this skill does not do

- **Calculate deadlines from triggering events.** If a complaint was served today and the answer is due in 21 days per local rules, the skill doesn't do that math — the student does, using the rule, and logs the resulting date. (Doing the math autonomously creates a liability the skill shouldn't own; rules vary by jurisdiction and court.)
- **File or serve anything.** The skill tracks dates; filing happens outside the plugin.
- **Auto-notify.** No scheduled notifications. The report surfaces warnings when invoked; it doesn't push. A cron job could be added later but would need explicit professor opt-in per clinic.
- **Check dates against local rules.** If the student logs a due date that contradicts local rules, the skill doesn't catch it; the plausibility band only flags dates far outside a typical range. This is another reason to calendar any non-routine deadline with `[VERIFY: confirm against local rule]`.
