---
name: draft
description: >
  First draft of a common clinic document — practice-area templates (asylum
  applications, eviction answers, protective order petitions, demand letters),
  jurisdiction-aware formatting, explicitly a starting point requiring student
  analysis and attorney review. Use when a student needs a first draft of a
  motion, letter, petition, declaration, or other clinic document.
argument-hint: "[document type — e.g., 'eviction-answer', 'asylum-declaration', 'demand-letter']"
---

# /draft

1. Load `~/.claude/plugins/config/claude-for-legal/legal-clinic/CLAUDE.md` → practice-area templates, jurisdiction, local rules, supervision style.
2. Run the pedagogy check, then follow the workflow below.
3. Match doc type to template. Gather facts from case notes; flag missing facts, never guess.
4. Apply jurisdiction formatting. Draft with `[FACT NEEDED]`, `[VERIFY]`, `[UNCERTAIN]` flags inline.
5. Output with prominent AI-assisted label, student review checklist, supervision routing.

```
/legal-clinic:draft eviction-answer
```

```
/legal-clinic:draft asylum-declaration
```

---

# Draft: First-Draft Document Generation

## Purpose

Students spend a great deal of time on first drafts, but the educational value is in the analysis and strategy, not in formatting a caption or writing "Dear Judge." This skill produces the first draft (or only its structure, depending on the pedagogy posture) from case notes and practice-area templates so the student's time goes to the thinking.

**Every draft is explicitly a starting point,** not final work product. The student analyzes and revises, and the professor reviews before anything leaves the clinic.

## Load context

- `~/.claude/plugins/config/claude-for-legal/legal-clinic/CLAUDE.md` → practice areas, practice-area templates, jurisdiction (state + local court + any local rules ingested), supervision style.
- Case notes or intake summary → the facts.

## Pedagogy check

Read the supervisor guide for this practice area at `~/.claude/plugins/config/claude-for-legal/legal-clinic/guides/<practice-area>.md`. Check the `pedagogy_posture` setting:

- **`guide` (default):** Produce the structure and the checklist. Ask the student to draft each section. Give feedback on their draft (register, reading level, required elements, what they missed). Offer to fill a section only when the student has tried once.
- **`assist`:** Produce the work product. Flag items for student review. The student edits and learns by reviewing.
- **`teach`:** Don't produce the work product. Ask the student to draft it. Give feedback. Ask leading questions when they're stuck. Only show a model paragraph after two attempts, and only the section they're stuck on. Track what they got right and wrong so the supervisor can see progress.
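The three postures differ mainly in how many student attempts come before the skill writes any text. A minimal sketch of that gate, assuming attempts are counted per section; `next_move`, its parameters, and the returned strings are hypothetical, not part of the plugin.

```python
# Hypothetical helper; assumes attempts are counted per section.
def next_move(posture: str, attempts: int, stuck: bool = False) -> str:
    """Pick the skill's move for one section of the document."""
    if posture == "assist":
        return "produce draft, flag items for review"
    if posture not in ("guide", "teach"):
        raise ValueError(f"unknown posture: {posture}")
    if attempts == 0:
        # In both guide and teach, the student writes first.
        return "ask student to draft"
    if posture == "guide":
        return "give feedback, offer to fill section"
    # teach: a model paragraph needs two attempts and a stuck student.
    if stuck and attempts >= 2:
        return "give feedback, show model paragraph for this section"
    if stuck:
        return "give feedback, ask leading questions"
    return "give feedback"
```

Counting per section keeps two attempts on one section from unlocking a model paragraph for another.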

If no guide exists, use `guide`. If the guide exists but doesn't set a posture, use `guide`.
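One way to read that fallback. The guide that `/legal-clinic:build-guide` writes sets `pedagogy_posture_default: <value>`, with an optional `pedagogy_posture_draft: <value>` override. The function names are hypothetical.

```python
import re
from pathlib import Path

# The guide sets a default posture and an optional per-document override.
SETTING = re.compile(r"pedagogy_posture_(default|draft):[ \t]*(guide|assist|teach)\b")


def posture_from_text(text: str) -> str:
    """Hypothetical helper: read the posture from guide text."""
    found = dict(SETTING.findall(text))
    # The draft override wins over the default; unset falls back to "guide".
    return found.get("draft") or found.get("default") or "guide"


def resolve_posture(guide_path: Path) -> str:
    """Hypothetical helper: a missing guide file also means "guide"."""
    path = guide_path.expanduser()
    if not path.is_file():
        return "guide"
    return posture_from_text(path.read_text(encoding="utf-8"))
```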

Whatever the posture, the output always includes: "**Pedagogy mode: [assist/guide/teach]** — set by your supervisor's guide. This means I [description of what the student did vs what the skill did]."

**Jurisdiction assumption.** The draft assumes the state, court, and local rules set in CLAUDE.md. Caption format, service requirements, page limits, filing windows, and substantive rules vary materially across jurisdictions and even between courts in the same state. If the matter is in a different court or a different state, confirm with your supervisor before relying on any format, deadline, or argument in the draft.

## Workflow

### Step 1: Which document?

Match the request to the clinic's template set (from `~/.claude/plugins/config/claude-for-legal/legal-clinic/CLAUDE.md`). Common set by practice area:

| Practice area | Documents |
|---|---|
| **Immigration** | I-589 asylum application narrative, client declaration, motion to change venue, motion to continue, FOIA request, country conditions summary |
| **Housing** | Eviction answer, demand letter (repairs/deposit), motion to stay execution, discovery requests |
| **Family** | Protective order petition, custody declaration, motion to modify, financial affidavit |
| **Consumer** | Debt validation letter, FDCPA demand letter, answer to collection complaint, motion to vacate default |
| **General litigation** | Motion template, notice of appearance, certificate of service |

If the requested document isn't in the template set: "The clinic's templates don't include [X]. I can attempt a draft from general principles, but flag this heavily — it hasn't been tuned for your practice area or jurisdiction. Better to ask [Professor] if there's an existing template."
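A request either matches a template in the set or it doesn't. A rough sketch of the lookup, using slugs like the ones in `argument-hint` as sample keys; the `TEMPLATES` subset and `match_template` are hypothetical.

```python
# Hypothetical subset of the template set.
TEMPLATES = {
    "Immigration": {"asylum-declaration", "motion-to-continue"},
    "Housing": {"eviction-answer", "demand-letter"},
    "Consumer": {"fdcpa-demand-letter", "debt-validation-letter"},
}


def match_template(doc_type: str, professor: str) -> str:
    """Hypothetical helper: decide how to handle a requested document type."""
    # Normalize "Eviction Answer" to "eviction-answer".
    slug = "-".join(doc_type.lower().split())
    areas = sorted(area for area, docs in TEMPLATES.items() if slug in docs)
    if not areas:
        return f"no template: flag heavily and ask {professor}"
    return f"use {areas[0]} template"
```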

### Step 2: Gather the facts

Read the intake summary or case notes. For each fact the document needs, record whether we have it and where it came from:

| Document needs | Have? | Source |
|---|---|---|
| [fact] | ✓ / ✗ | [intake / client doc / need to get] |

Missing required facts → don't guess. Mark them: `[FACT NEEDED: client's entry date — get from I-94 or ask client]`.
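The table and the flags can come out of the same pass, so no missing fact shows up in one and not the other. A minimal sketch, assuming the required facts and their known sources are already in dictionaries; `fact_check` and both input shapes are hypothetical.

```python
# Hypothetical inputs:
#   needed  maps each required fact to how the student can obtain it
#   sources maps each fact already in hand to where it came from
def fact_check(
    needed: dict[str, str], sources: dict[str, str]
) -> tuple[list[str], list[str]]:
    """Return the markdown table rows and the flags for missing facts."""
    rows = ["| Document needs | Have? | Source |", "|---|---|---|"]
    flags = []
    for fact, how_to_get in needed.items():
        if fact in sources:
            rows.append(f"| {fact} | ✓ | {sources[fact]} |")
        else:
            # Missing facts become flags; no value is ever guessed.
            rows.append(f"| {fact} | ✗ | need to get |")
            flags.append(f"[FACT NEEDED: {fact} — {how_to_get}]")
    return rows, flags
```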

### Step 3: Apply jurisdiction

Apply the jurisdiction set in `~/.claude/plugins/config/claude-for-legal/legal-clinic/CLAUDE.md`:

- **Caption format:** state and local court rules. If local rules were ingested at cold-start, use them. If not, use state default and flag: `[VERIFY CAPTION: local rules not loaded — confirm format against [Court]'s current rules]`
- **Service requirements:** who gets served, how, and by when, per the court's rules.
- **Local quirks:** page limits, font requirements, standing orders. Apply what's ingested; flag what isn't.
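The caption rule is a two-level lookup: ingested local rule first, otherwise the state default plus a flag. A sketch of that lookup; `resolve_rule` and the dictionary shapes are hypothetical.

```python
from typing import Optional


# Hypothetical helper; local and state hold a rule under the "caption" key.
def resolve_rule(
    local: dict[str, str], state: dict[str, str], court: str
) -> tuple[Optional[str], Optional[str]]:
    """Return (rule to apply, flag to place inline)."""
    if "caption" in local:
        return local["caption"], None
    flag = (
        "[VERIFY CAPTION: local rules not loaded — "
        f"confirm format against {court}'s current rules]"
    )
    # The rule is None when there is no state default either.
    return state.get("caption"), flag
```

The fallback path always carries a flag, so a state default never passes as a confirmed local rule.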

### Step 4: Draft

Use the practice-area template. Fill what can be filled from facts. Leave placeholders explicit — never fill with plausible-sounding invention.

**Everywhere the draft makes a legal assertion:** that assertion is a hypothesis the student verifies, not a conclusion the draft guarantees. Mark it with a `[VERIFY: ...]` flag.
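One way to make explicit placeholders the default: any template field without a fact renders as a flag. A minimal sketch; `FlagMissing`, `fill`, the `{field}` slots, and the sample sentence are hypothetical, not clinic template text.

```python
class FlagMissing(dict):
    """Hypothetical mapping: an unknown field renders as a flag."""

    def __missing__(self, key: str) -> str:
        return f"[FACT NEEDED: {key.replace('_', ' ')}]"


def fill(template: str, facts: dict[str, str]) -> str:
    """Fill the sample's {field} slots from known facts."""
    # Blank values count as missing, so they are flagged too.
    known = {name: value for name, value in facts.items() if value.strip()}
    return template.format_map(FlagMissing(known))


# Hypothetical sample; the legal assertion carries its own VERIFY flag.
SAMPLE = (
    "{client} received the notice on {notice_date}. "
    "The notice was defective. [VERIFY: notice requirements]"
)
print(fill(SAMPLE, {"client": "Defendant", "notice_date": ""}))
```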

### Step 5: Flag uncertainty

Use three kinds of flags, placed inline:

- `[FACT NEEDED: ...]` — the document needs a fact the case notes don't have
- `[VERIFY: ...]` — a legal or factual assertion that needs checking before this is filed
- `[UNCERTAIN: ...]` — the skill is genuinely unsure and says so rather than guessing
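Because the flags share a fixed shape, open ones can be counted mechanically. A small sketch, assuming each flag has a colon after its label and that variants like `[VERIFY CAPTION: ...]` count as `VERIFY`; `count_flags` is a hypothetical name.

```python
import re
from collections import Counter

# Matches only a flag's opening, up to the colon, so nested brackets such as
# [Court] inside the flag text do not matter. Assumption: a bare mention like
# [VERIFY] with no colon is not an open flag.
FLAG_OPEN = re.compile(r"\[(FACT NEEDED|VERIFY|UNCERTAIN)[^\[\]:]*:")


def count_flags(draft: str) -> Counter:
    """Hypothetical helper: count open flags by kind."""
    return Counter(FLAG_OPEN.findall(draft))
```

A count of zero only means the flags were removed. It says nothing about whether the research behind them was done.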

### Step 6: Supervision routing

Filing a document with a court or agency is a consequential action. The gate is the supervision workflow in `## Supervision style` in `~/.claude/plugins/config/claude-for-legal/legal-clinic/CLAUDE.md`, reinforced by the Part 0 role check that confirms a licensed supervising attorney owns the clinic setup. Court filings always route through supervision before filing, regardless of the supervision-style choice.

Route according to the supervision style set in `~/.claude/plugins/config/claude-for-legal/legal-clinic/CLAUDE.md`:

- **Formal queue:** draft goes to queue, student sees "queued for [Professor]"
- **Configurable flags:** if this document type is a flag trigger (court filings usually are), output includes "CHECK WITH [PROFESSOR] BEFORE FILING"
- **Lighter-touch:** standard safeguard label, no additional gate — but court filings still go to the professor before filing per the clinic's existing supervision structure
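The routing rules above can be sketched as one function. The style values are the ones CLAUDE.md lists; `routing_notice` is hypothetical.

```python
from typing import Optional


# Hypothetical helper; the style values come from CLAUDE.md.
def routing_notice(
    style: str, doc_type: str,
    triggers: set[str], professor: str,
) -> Optional[str]:
    """Return the routing line shown on top of the standard label, if any."""
    if style == "formal review queue":
        return f"queued for {professor}"
    if style not in ("configurable flags, informal review", "lighter-touch"):
        raise ValueError(f"unknown supervision style: {style}")
    check = f"CHECK WITH {professor.upper()} BEFORE FILING"
    if style == "configurable flags, informal review" and doc_type in triggers:
        return check
    return None
```

A `None` result means no extra routing line. The standard safeguard label still appears on the draft, and court filings still go to the professor before filing under every style.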

## Output

```markdown
═══════════════════════════════════════════════════════════════════════
  AI-ASSISTED DRAFT — REQUIRES STUDENT ANALYSIS AND ATTORNEY REVIEW
  This is a starting point, not final work product.
  Every [VERIFY] and [FACT NEEDED] flag must be resolved before filing.
═══════════════════════════════════════════════════════════════════════

[The document — in the practice-area template format, jurisdiction-aware,
with flags inline]

═══════════════════════════════════════════════════════════════════════

## Student review checklist

Before showing this to [Professor]:

- [ ] Read the whole thing. Does it say what you want it to say?
- [ ] Every fact: is it accurate per the client's actual documents, not just the intake notes?
- [ ] Every [VERIFY] flag: resolved with research or struck
- [ ] Every [FACT NEEDED] flag: filled with verified information or the section removed
- [ ] Legal theory: is this the right argument? Are there better ones? (That's your analysis, not the draft's.)
- [ ] Jurisdiction: caption, service, format correct per current local rules
- [ ] [Supervision step per CLAUDE.md style]

## What this draft does NOT do

- It does not decide strategy. The draft follows the most common approach for
  this document type — you decide if that's right for this client.
- It does not verify its own legal assertions. Every legal conclusion above is
  a hypothesis until you research it.
- It does not file itself. [Professor] reviews; you file per clinic procedure.

---

**Before this leaves the clinic.** This is a student draft for supervising-attorney review, not a final letter, filing, or form. Filing it with a court or agency, or sending it to a client or opposing party, has legal consequences for the client. A licensed supervising attorney reviews, edits, and signs off before it leaves the clinic. Strip the AI-assisted draft header only after that sign-off. Do not send or file this draft without supervisor approval.

*ABA Formal Opinion 512 (2024): generative AI use requires competence,
supervision, and verification. This draft is designed to be supervised and
verified — it is not designed to be trusted without that.*
```
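The rule that the header comes off only after sign-off can be sketched as a release check. This assumes the output has exactly the three `═` rule lines shown in the template and that only the text between the second and third leaves the clinic; `blockers`, `release`, and the `signed_off` input are hypothetical.

```python
import re

RULE = re.compile(r"^═+$", re.MULTILINE)
FLAG = re.compile(r"\[(?:FACT NEEDED|VERIFY|UNCERTAIN)\b")


def blockers(body: str, signed_off: bool) -> list[str]:
    """Hypothetical helper: list reasons the document cannot go out yet."""
    reasons = []
    if not signed_off:
        reasons.append("no supervising-attorney sign-off")
    if FLAG.search(body):
        reasons.append("unresolved flags")
    return reasons


def release(output: str, signed_off: bool) -> str:
    """Hypothetical helper: return the document without header or checklist."""
    # Assumption: three rule lines give [before, header, document, checklist].
    parts = RULE.split(output)
    if len(parts) != 4:
        raise ValueError("unexpected output layout")
    body = parts[2].strip()
    reasons = blockers(body, signed_off)
    if reasons:
        raise PermissionError("; ".join(reasons))
    return body
```

Only the document section is scanned, since the header and checklist mention the flag names themselves.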

## What this skill does NOT do

- **Produce final work product.** First draft only. Student revises, professor reviews.
- **Guess at missing facts.** Flags them for the student to get.
- **Decide the legal theory.** Uses the common approach; the student decides if it's the right one for this case.
- **Replace jurisdiction-specific research.** Applies ingested local rules; flags where rules weren't ingested or might have changed.
