---
name: form-generation
description: >
  Reference: DEPRECATED. Use `/draft` instead. This skill has been folded into
  the draft skill, which handles practice-area document generation, including
  form population. Kept as a redirect for migration.
user-invocable: false
---

# [DEPRECATED] Form Generation → see `/draft`

This skill was folded into `skills/draft/` during the v2 rebuild. The `/draft`
command generates first drafts of all clinic documents and handles form
population (asylum applications, eviction answers, protective order petitions,
etc.), using practice-area templates and jurisdiction-aware formatting.

**Use `/draft [document type]` instead.**

See `skills/draft/SKILL.md` for the full workflow.
