---
name: memo
description: >
  IRAC-scaffolded case analysis memo with research gaps flagged. Produces the
  scaffold, not the analysis: Rule blocks are marked RESEARCH NEEDED,
  Application blocks hold STUDENT ANALYSIS prompts, and the Conclusion is left
  blank. Use when a student needs to scaffold a case analysis memo, write up
  their analysis, or build an IRAC memo for a case.
argument-hint: "[optional: specific issue to focus on]"
---

# /memo

1. Load `~/.claude/plugins/config/claude-for-legal/legal-clinic/CLAUDE.md` → practice areas, jurisdiction.
2. Read the intake summary and case notes, then follow the workflow below.
3. Frame each issue as a question and scaffold IRAC for it: Rule blocks are marked RESEARCH NEEDED, Application blocks hold STUDENT ANALYSIS prompts, and the Conclusion is left blank.
4. List strengths, weaknesses, and open questions, then summarize the research gaps.
5. Output the memo with a prominent "the analysis is yours" label.

```
/legal-clinic:memo
```

---

# Memo: Internal Case Analysis

## Purpose

The case analysis memo is where the student's thinking lives. This skill provides the IRAC scaffolding and flags the research gaps — the student fills in the analysis.

**The analysis is the student's.** This skill structures; it doesn't conclude.

## Load context

- `~/.claude/plugins/config/claude-for-legal/legal-clinic/CLAUDE.md` → practice areas, jurisdiction, supervision style.
- Intake summary and case notes → facts.

## Pedagogy check

Read the supervisor guide for this practice area at `~/.claude/plugins/config/claude-for-legal/legal-clinic/guides/<practice-area>.md`. Check the `pedagogy_posture` setting:

- **`guide` (default):** Produce the IRAC structure and the research-gap list. Ask the student to draft each rule statement themselves from research, rather than giving them a framework. Give feedback on what they wrote. Offer to fill the framework rule for a section only when the student has tried once.
- **`assist`:** Produce the memo scaffold, fill in what can be filled, and flag items for student review. The student edits and learns by reviewing. (Note: even in `assist`, this skill leaves the `[STUDENT ANALYSIS]` and `[STUDENT CONCLUSION]` blocks blank by design. It produces the IRAC scaffold and the framework rule statement, not the application or the conclusion.)
- **`teach`:** Don't produce the framework or the scaffold content. Ask the student to frame the issues, state the rules from their research, and do the application. Give feedback. Ask leading questions when they're stuck. Only show a model rule statement or a model application paragraph after two attempts, and only for the section they're stuck on. Track what they got right and wrong so the supervisor can see progress.

If no guide exists, use `guide`. If the guide exists but doesn't set a posture, use `guide`.
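The fallback order can be sketched in a few lines of Python. This is a minimal sketch that reads the posture in the format `/legal-clinic:build-guide` writes: a `pedagogy_posture_default` setting plus an optional per-document override, `pedagogy_posture_memo`. The names `posture_from_text` and `resolve_posture` are hypothetical.

```python
import re
from pathlib import Path

DEFAULT_POSTURE = "guide"

# The memo override is checked first, then the guide's default,
# e.g. "pedagogy_posture_memo: teach".
POSTURE_LINES = [
    re.compile(rf"{key}:[ \t]*(assist|guide|teach)\b")
    for key in ("pedagogy_posture_memo", "pedagogy_posture_default")
]


def posture_from_text(guide_text: str) -> str:
    """Hypothetical helper: read the posture from a guide's contents."""
    for pattern in POSTURE_LINES:
        match = pattern.search(guide_text)
        if match is not None:
            return match.group(1)
    return DEFAULT_POSTURE  # guide exists but sets no posture


def resolve_posture(guides_dir: str, practice_area: str) -> str:
    """Hypothetical helper: find <practice-area>.md and return its posture."""
    guide = Path(guides_dir).expanduser() / f"{practice_area}.md"
    if not guide.is_file():
        return DEFAULT_POSTURE  # no guide for this practice area
    return posture_from_text(guide.read_text(encoding="utf-8"))
```

Both fallback paths land on `guide`, so a missing guide or setting never switches the skill into `assist` and hands the student a framework the supervisor didn't ask for.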

Whatever the posture, the output always includes: "**Pedagogy mode: [assist/guide/teach]** — set by your supervisor's guide. This means I [description of what the student did vs what the skill did]."

## Workflow

### Step 1: Frame the issues

From the intake summary and case notes, identify the legal questions this case presents.

State each as a question. Not "habitability" but "Can the client assert a habitability defense to the eviction based on the broken heater, and if so, does it offset the rent owed?"

If there are multiple issues, each gets its own IRAC block.

### Step 2: Scaffold the IRAC

For each issue:

**Issue:** Stated as a question (from Step 1).

**Rule:** This is a research gap, not a conclusion. State what the student needs to find:

> `[RESEARCH NEEDED: [State] habitability doctrine — warranty of habitability
> elements, what conditions qualify, remedies available including rent offset.
> Start with: [State] landlord-tenant statute, then case law on heater/heat
> specifically. See /research-start for a roadmap.]`

If the pedagogy posture allows a framework (`assist`, or `guide` once the student has tried) and the skill has high confidence in the general rule (e.g., "most states recognize an implied warranty of habitability"), state it as a starting point, **but explicitly mark it as unverified**:

> *Framework (unverified — confirm for [State]):* Most jurisdictions recognize
> an implied warranty of habitability requiring landlords to maintain
> conditions fit for human occupation. Breach may give rise to rent withholding,
> repair-and-deduct, or rent abatement.
> `[VERIFY: [State]'s specific elements and remedies]`
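Both marker types above nest brackets (`[State]` sits inside the block) and can wrap across blockquote lines, which matters when the research gaps summary pulls every RESEARCH NEEDED block into one list. The sketch below shows one way to collect them by counting bracket depth instead of stopping at the first `]`. It assumes every marker opens with `[LABEL:` and has balanced brackets; `extract_markers` is a hypothetical name.

```python
def extract_markers(memo: str, label: str) -> list[str]:
    """Hypothetical helper: return the body of every "[LABEL: ...]" block."""
    opener = f"[{label}:"
    found = []
    start = memo.find(opener)
    while start != -1:
        depth = 0
        # Walk forward until the bracket that opened this marker is closed.
        for end in range(start, len(memo)):
            if memo[end] == "[":
                depth += 1
            elif memo[end] == "]":
                depth -= 1
                if depth == 0:
                    break
        else:
            # Assumption: brackets are balanced, so an unclosed marker is an error.
            raise ValueError(f"unclosed {opener} at offset {start}")
        body = memo[start + len(opener):end]
        # Drop blockquote prefixes and rejoin wrapped lines into one string.
        lines = (line.lstrip("> ").strip() for line in body.splitlines())
        found.append(" ".join(line for line in lines if line))
        start = memo.find(opener, end)
    return found


sample = (
    "> `[RESEARCH NEEDED: [State] habitability doctrine.\n"
    "> Start with: [State] landlord-tenant statute.]`\n"
    "> `[VERIFY: [State]'s specific elements and remedies]`\n"
)
gaps = extract_markers(sample, "RESEARCH NEEDED")
checks = extract_markers(sample, "VERIFY")
```

Matching on the colon also skips bare mentions such as `[RESEARCH NEEDED]` in the memo's banner.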

**Application:** This is where the student's analysis goes. Scaffold the structure, don't fill it:

> `[STUDENT ANALYSIS: Apply the rule to the facts. Key facts to address:
> - Heater broken since November — how long is "unreasonable"?
> - Client notified landlord [when? how? documented?]
> - Landlord's response or lack thereof
> - [State]-specific: does client need to have given written notice?
>   deposited rent in escrow? other procedural prerequisites?]`

List the facts that matter. Let the student do the applying.

**Conclusion:** Explicitly blank:

> `[STUDENT CONCLUSION: Based on your research and analysis above, what's the
> likely outcome? How strong is this defense? What are the weaknesses?]`
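Put together, the four parts of Step 2 amount to a small template per issue. The following is a rough sketch rather than the skill's implementation: `Issue`, `scaffold_issue`, and their fields are hypothetical, and refusing outright under `teach` is an assumed simplification of that posture.

```python
from dataclasses import dataclass
from typing import Optional


@dataclass
class Issue:
    """Hypothetical container for the inputs to one IRAC block."""
    question: str
    research_needed: str
    key_facts: list[str]
    framework: Optional[str] = None  # general rule, always unverified


def scaffold_issue(number: int, issue: Issue, posture: str,
                   student_tried: bool = False) -> str:
    """Hypothetical helper: render one IRAC block with A and C left as prompts."""
    if posture == "teach":
        # Assumption: under teach the student builds the scaffold, so refuse.
        raise ValueError("teach posture: ask the student to frame the issue")
    if not issue.question.rstrip().endswith("?"):
        raise ValueError("state the issue as a question")

    lines = [f"## Issue {number}: {issue.question}", "", "### Rule", ""]
    # assist shows the framework; guide only after the student has tried once.
    if issue.framework and (posture == "assist" or student_tried):
        lines += [
            f"*Framework (unverified; confirm for [State]):* {issue.framework}",
            "[VERIFY: [State]'s specific elements and remedies]",
            "",
        ]
    lines += [f"[RESEARCH NEEDED: {issue.research_needed}]", ""]

    # Application lists the facts that matter but applies nothing.
    facts = "\n".join(f"- {fact}" for fact in issue.key_facts)
    lines += [
        "### Application",
        "",
        f"[STUDENT ANALYSIS: Apply the rule to the facts. Key facts to address:\n{facts}]",
        "",
        "### Conclusion",
        "",
        "[STUDENT CONCLUSION: What's the likely outcome? What are the weaknesses?]",
    ]
    return "\n".join(lines)


heater = Issue(
    question="Can the client assert a habitability defense based on the broken heater?",
    research_needed="[State] warranty of habitability elements and remedies",
    key_facts=["Heater broken since November", "Landlord's response or lack thereof"],
    framework="Most jurisdictions recognize an implied warranty of habitability.",
)
block = scaffold_issue(1, heater, posture="guide")
```

`Issue` has no field for an application or a conclusion, so the sketch can only ever emit prompts in those two sections.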

### Step 3: Identify strengths, weaknesses, open questions

Put these after the IRAC blocks, separate from the issue-by-issue scaffold:

**Strengths (apparent from facts — student should test these):**
- [Fact that seems helpful and why]

**Weaknesses (apparent from facts — student should assess how serious):**
- [Fact that seems harmful and why]
- `[UNCERTAIN: whether [X] is actually a weakness — depends on [State] rule on [Y]]`

**Open questions (things the memo can't answer without more info):**
- Factual: [what we don't know from the client]
- Legal: [what needs research]
- Strategic: [judgment calls for the student/professor]

## Output

```markdown
═══════════════════════════════════════════════════════════════════════
  AI-ASSISTED SCAFFOLD — THE ANALYSIS IS YOURS TO WRITE
  Every [RESEARCH NEEDED] and [STUDENT ANALYSIS] block is a prompt, not
  a placeholder to delete. The thinking happens when you fill them in.
═══════════════════════════════════════════════════════════════════════

# Case Analysis Memo: [Client] — [Matter]

**Date:** [date] | **By:** [student] | **For:** [Professor]

---

## Bottom line

[Take the case / Decline because X / Need more info on Y — next step is Z]

---

## Issues Presented

1. [Issue as question]
2. [Issue as question]

---

## Issue 1: [Issue]

### Rule

[Framework starting point with VERIFY flags, and RESEARCH NEEDED blocks]

### Application

[STUDENT ANALYSIS scaffold with the facts that matter]

### Conclusion

[STUDENT CONCLUSION — blank]

---

[repeat for each issue]

---

## Strengths

[list with caveats]

## Weaknesses

[list with UNCERTAIN flags where applicable]

## Open Questions

**Factual:** [list]
**Legal:** [list; these feed /research-start]
**Strategic:** [list; these are for discussion with [Professor]]

---

## Research gaps summary

[Every RESEARCH NEEDED block pulled out into one list, so the student can
work through them systematically — and can run /research-start on each]

═══════════════════════════════════════════════════════════════════════

## What this memo is NOT

This is a scaffold, not an analysis. The [STUDENT ANALYSIS] blocks are where
the educational value lives — filling them in is the work. A memo where those
blocks are still empty is a memo that hasn't been written yet.

---

**Cite verification — required before use.** Any framework rules, cases, or statutes suggested above were generated by an AI model and have not been verified. Before relying on any citation — or including it in client work — run it through Westlaw, CourtListener, or your clinic's research platform for accuracy and current good-law status. Flag unverified citations to your supervisor.

**Source attribution.** Tag every suggested citation in the scaffold with where it came from: `[Westlaw]`, `[CourtListener]`, or the MCP tool name for citations retrieved from a legal research connector; `[web search — verify]` for web-search citations; `[model knowledge — verify]` for citations recalled from training data; `[user provided]` for citations the supervising attorney or case file supplied. Citations tagged `verify` carry higher fabrication risk than tool-retrieved citations and should be checked first. Never strip or collapse the tags — they are the supervisor's fastest signal about which citations to verify.

**No silent supplement.** If a query to a configured research tool returns few or no results for a rule the memo needs, say so and stop. Do NOT fill the gap from web search or model knowledge without asking. Say: "The search returned [N] results from [tool]. Coverage appears thin for [rule / issue]. Options: (1) broaden the search query, (2) try a different research tool, (3) search the web — results will be tagged `[web search — verify]` and should be checked against a primary source before relying, or (4) leave `[RULE TO VERIFY]` and stop. Which would you like?" The supervising attorney decides whether to accept lower-confidence sources.
```
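The source-attribution rule in the template comes down to two checks: every citation carries a tag, and `verify`-tagged citations are reviewed first. A minimal sketch, assuming each citation is a single string that ends with its bracketed tag; `review_order` is a hypothetical name and the "Authority" entries are placeholders, not real citations.

```python
import re

# Assumption: the source tag is the last bracketed span in the citation string.
TAG = re.compile(r"\[([^\[\]]+)\]\s*$")


def review_order(citations: list[str]) -> list[str]:
    """Hypothetical helper: reject untagged citations, list verify-tagged first."""
    keyed = []
    for citation in citations:
        match = TAG.search(citation)
        if match is None:
            raise ValueError(f"citation has no source tag: {citation!r}")
        # False sorts before True, so verify-tagged citations come first.
        keyed.append((not match.group(1).endswith("verify"), citation))
    # sorted() is stable: order within each group is kept and tags stay intact.
    return [citation for _, citation in sorted(keyed, key=lambda pair: pair[0])]


# Placeholder entries; \u2014 is the dash used inside the template's tags.
queue = review_order([
    "Authority A [Westlaw]",
    "Authority B [model knowledge \u2014 verify]",
    "Authority C [user provided]",
    "Authority D [web search \u2014 verify]",
])
```

Raising on a missing tag, instead of guessing a source, keeps an untagged citation from passing as a tool-retrieved one.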

## What this skill does NOT do

- **Write the analysis.** It scaffolds the IRAC and flags the gaps. The student reasons through the application.
- **Provide verified rules.** Every rule statement is explicitly unverified until the student researches it.
- **Reach conclusions.** The C in IRAC is blank on purpose.
- **Replace the conversation with the professor.** The Open Questions / Strategic section is the agenda for that conversation, not a substitute.

## Close with the next-steps decision tree

End with the next-steps decision tree per CLAUDE.md `## Outputs`. Customize the options to what this skill just produced — the five default branches (draft the X, escalate, get more facts, watch and wait, something else) are a starting point, not a lock-in. The tree is the output; the lawyer picks.

