---
name: plain-language-letters
description: >
  Reference: DEPRECATED — use `/client-letter` for routine correspondence or
  `/status client` for substantive updates. Split into these two narrower skills
  during the v2 rebuild. Kept as a redirect for migration.
user-invocable: false
---

# [DEPRECATED] Plain-Language Letters → see `/client-letter` and `/status client`

This skill was split during the v2 rebuild:

- **Routine correspondence** (appointment confirmations, document requests, brief
  "we filed it" updates) → `skills/client-letter/` — use `/client-letter [type]`

- **Substantive client status updates** → `skills/status/` in client-facing
  mode — use `/status client`

Both apply the plain-language standards (reading level, no jargon) from CLAUDE.md.

See the SKILL.md files in `skills/client-letter/` and `skills/status/` for the full workflows.
