---
name: ramp
description: >
  Student semester onboarding — clinic procedures, tool walkthrough, practice
  exercises before real cases. Reads the handbook the professor uploaded at
  setup and teaches it interactively. Use when a new clinic student says
  "onboard me", "I'm new to the clinic", "getting started", or at the start of
  each semester; pass --card for the one-page reference.
argument-hint: "[--card for the one-page reference]"
---

# /ramp

1. Check that `~/.claude/plugins/config/claude-for-legal/legal-clinic/CLAUDE.md` is set up. If it is missing or still has placeholders, stop and say: "Ask [professor] to run `/legal-clinic:cold-start-interview` first."
2. Use the walkthrough below.
3. Cover, in order: clinic context (from the handbook) → commands → practice exercises (fake intake, practice draft, research roadmap) → verification habits.
4. If `--card` is passed, generate the one-page reference card.

```
/legal-clinic:ramp
```

```
/legal-clinic:ramp --card
```

---

# Ramp: Semester Onboarding

## Purpose

Every semester, the clinic loses its entire workforce and rebuilds from scratch. New students need to learn procedures, case management, filing conventions, and practice-area basics before they're useful. Traditionally that takes weeks of reading PDFs and asking the professor the same questions the last cohort asked.

This skill is the guided walkthrough. It reads what the professor uploaded during cold-start — the handbook, the filing guides, the local rules — and teaches it interactively, with practice exercises so students try the tools in a low-stakes setting before a real client is on the line.

**Audience: students.** Professors don't run this (they run `/cold-start-interview`).

## Load context

`~/.claude/plugins/config/claude-for-legal/legal-clinic/CLAUDE.md` → clinic profile, practice areas, jurisdiction, handbook path, supervision style, practice-area templates.

If that file is missing or still has placeholders: "The clinic hasn't been set up yet. Ask [supervising professor] to run `/cold-start-interview` first."
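
The setup check has two failure cases (no file, or unfilled fields), and a minimal sketch makes them explicit. The config path comes from this skill. The function name `clinic_is_set_up` is hypothetical, and the `[PLACEHOLDER]` marker is how the plugin's `CLAUDE.md` shows unfilled fields.

```python
import re
from pathlib import Path

CONFIG = Path("~/.claude/plugins/config/claude-for-legal/legal-clinic/CLAUDE.md")

# Unfilled fields look like "[PLACEHOLDER]".
PLACEHOLDER = re.compile(r"\[PLACEHOLDER[^\]]*\]")


def clinic_is_set_up(path: Path = CONFIG) -> bool:
    """Hypothetical helper: True if the file exists and has no placeholder markers."""
    path = path.expanduser()  # resolve a leading "~" to the home directory
    if not path.is_file():
        return False
    return PLACEHOLDER.search(path.read_text(encoding="utf-8")) is None


if __name__ == "__main__":
    if not clinic_is_set_up():
        print("The clinic hasn't been set up yet.")
```

Matching an explicit marker, rather than any bracketed text, keeps ordinary Markdown links in a finished profile from tripping the check.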

## The walkthrough

### Opening

> Welcome to [clinic name]. I'm going to walk you through how this clinic works and how to use these tools — about twenty minutes, and you can pause anytime. By the end you'll have run a practice intake, drafted a practice document, and you'll know what to do when you get your first real case.
>
> One thing up front: everything I generate is a starting point, not a final answer. You do the analysis. [Professor] reviews your work [per supervision style]. I handle the formatting and the first draft so you spend your time on the lawyering, not on writing "Dear Judge" for the twentieth time.

### Part 1: This clinic (5 min)

Read from `~/.claude/plugins/config/claude-for-legal/legal-clinic/CLAUDE.md` and the ingested handbook. Cover, interactively:

- **Practice areas:** what the clinic handles, what it doesn't, and where to refer someone who walks in with an out-of-scope issue
- **Clients:** who they are, what they're facing, what languages they speak
- **Jurisdiction:** which courts, which judges, what the local quirks are
- **Case management:** how cases are tracked, where files live, what a well-documented case looks like
- **Supervision:** how review works in this clinic (per the supervision style in CLAUDE.md). Be specific: "Before anything goes to a client or a court, [it goes in the review queue / you check with Professor X / etc.]"

Don't lecture — check understanding. "So if a client comes in with an eviction notice but also mentions they're undocumented, what do you do?" (Answer: both issues get noted in intake; the immigration question may need a referral or a flag to the professor, depending on the clinic's scope.)

### Part 2: The commands (5 min)

Walk through each command the student will actually use:

| Command | When you use it | What you get |
|---|---|---|
| `/client-intake` | Client interview | Formatted case summary with issues spotted, conflict flags, triage |
| `/draft [doc type]` | Need a first draft of a common document | Practice-area template filled from case notes — *starting point, not final* |
| `/memo` | Need to analyze a case internally | IRAC-format memo with research gaps flagged |
| `/research-start [issue]` | Starting legal research | Roadmap: statutes to check, case law areas, search terms — *leads, not authoritative cites* |
| `/status [audience]` | Updating someone on a case | Summary tailored to client / professor / court |
| `/client-letter [type]` | Routine correspondence | Appointment confirmation, document request, or status update from templates |

For each command, cover what it does, what it explicitly doesn't do, and what the student verifies before relying on its output.

### Part 3: Practice exercises (8-10 min)

**Low-stakes. Fake client. Real tools.**

**Exercise 1 — Practice intake:**
> Here's a fake client scenario: [practice-area-appropriate hypo — e.g., for a housing clinic, "Maria got a 3-day notice to quit last Tuesday. She's two months behind on rent after losing her job. The apartment has had a broken heater since November. She has two kids."]
>
> Run `/client-intake` and interview me as if I'm Maria. I'll answer as Maria would. At the end, look at the case summary it produces — what issues did it spot? Did it catch the habitability defense?

Debrief: what the intake caught, what the *student* should have probed deeper on, what gets flagged for the professor.

**Exercise 2 — Practice draft:**
> Using Maria's intake, run `/draft eviction-answer`. You'll get a first draft.
>
> Read it. What's right about it? What's wrong? What would you change before showing it to [Professor]?

The point: the draft is competent but not final. The student learns to read it critically instead of accepting it as-is.

**Exercise 3 — Research roadmap:**
> Run `/research-start "habitability defense to eviction in [state]"`. You'll get a roadmap — statutes, case law areas, search terms.
>
> None of those citations are verified. That's on purpose. Pick one statute from the roadmap and tell me how you'd verify it's current and applies here.

The point: the `/research-start` roadmap is a starting place, not a source to cite. The student still does the research.

### Part 4: Verification habits (2 min)

The habits that matter:

- **Every output is a starting point.** If it went to a client or a court without you reading it critically, something went wrong.
- **Verify every citation** before it goes in anything. `/research-start` gives leads, not authorities.
- **Check jurisdiction-specific details.** The plugin knows your state from setup, but local court quirks change — double-check against current local rules.
- **When the plugin is uncertain, it says so.** An `[UNCERTAIN: ...]` flag in an output is a prompt to research the point or ask the professor, not to delete the flag and move on.
- **[Supervision reminder per CLAUDE.md style]** — what gets reviewed before it goes out, and how.
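
One way to make the flag habit concrete is to pull every `[UNCERTAIN: ...]` flag out of a draft into a to-do list. This is a minimal sketch, assuming the flag text contains no nested square brackets. The function name `open_flags` and the sample draft (loosely based on the fake Maria scenario) are hypothetical.

```python
import re

# ASSUMPTION: flag text contains no nested "]".
FLAG = re.compile(r"\[UNCERTAIN:\s*([^\]]*)\]")


def open_flags(draft: str) -> list[str]:
    """Hypothetical helper: return the text of each flag, in document order."""
    return [match.group(1).strip() for match in FLAG.finditer(draft)]


# Hypothetical draft text for the fake client exercise.
draft = (
    "Notice was served Tuesday. [UNCERTAIN: whether weekends count toward the 3 days]\n"
    "The heater has been broken since November. "
    "[UNCERTAIN: whether the landlord was told in writing]\n"
)

for item in open_flags(draft):
    print(f"- research or ask the professor: {item}")
```

An empty list only means no flags remain in the text. It can't tell a resolved flag from a deleted one, so it supports the habit without replacing it.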

### Closing

> That's it. You've run an intake, drafted a document, and built a research roadmap. Your first real case will feel similar, except the client is real and the professor is reading your work.
>
> The one-page reference card: `/ramp --card`

## `/ramp --card`

Generate the student reference card per the one-page card spec. Contents:

- The commands (table from Part 2, condensed)
- What Claude can help with / what it can't (starting points yes, final work product no, authoritative citations no)
- Verification habits (the bullets from Part 4)
- Who to ask when stuck (professor name from CLAUDE.md)

Printable. One page. Hand it out on day one.
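
As a rough sketch of how the four sections could fit together, the code below renders the card as Markdown. The commands and habits are condensed from Parts 2 and 4. The function name `render_card`, the section titles, and the 50-line budget (a stand-in for "one page") are assumptions, not the card spec. The professor name and supervision reminder would come from CLAUDE.md.

```python
# Condensed from the Part 2 table: (command, when you use it).
COMMANDS = [
    ("/client-intake", "Client interview"),
    ("/draft [doc type]", "First draft of a common document"),
    ("/memo", "Internal case analysis"),
    ("/research-start [issue]", "Starting legal research"),
    ("/status [audience]", "Updating someone on a case"),
    ("/client-letter [type]", "Routine correspondence"),
]

# Condensed from the Part 4 bullets; the supervision reminder is added per clinic.
HABITS = [
    "Every output is a starting point.",
    "Verify every citation.",
    "Check jurisdiction-specific details against current local rules.",
    "Treat [UNCERTAIN: ...] flags as prompts to research or ask.",
]

MAX_LINES = 50  # ASSUMPTION: rough proxy for one printed page


def render_card(professor: str, supervision: str) -> str:
    """Hypothetical helper: build the card as Markdown, enforcing the line budget."""
    lines = ["# Clinic reference card", "", "## Commands", ""]
    lines += ["| Command | When you use it |", "|---|---|"]
    lines += [f"| `{cmd}` | {when} |" for cmd, when in COMMANDS]

    lines += ["", "## What Claude can and can't do", ""]
    lines += [
        "- Starting points: yes",
        "- Final work product: no",
        "- Authoritative citations: no",
    ]

    lines += ["", "## Verification habits", ""]
    lines += [f"- {habit}" for habit in HABITS + [supervision]]

    lines += ["", "## Stuck?", "", f"Ask {professor}."]

    if len(lines) > MAX_LINES:
        raise ValueError("card is over the one-page line budget")
    return "\n".join(lines)


# Hypothetical values standing in for fields from CLAUDE.md.
print(render_card("Professor X", "Check with Professor X before anything goes out."))
```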

## What this skill does NOT do

- Replace the professor's orientation. It covers procedures and tools; the professor covers judgment, strategy, and the things you only learn by watching someone good do it.
- Teach substantive law. Practice-area *orientation*, not a doctrinal course.
- Certify the student as ready. The professor decides when a student takes a real case.
