---
name: research-start
description: >
  Research roadmap for a legal issue — statutes to check, case law areas to
  investigate, regulatory frameworks, Westlaw search terms. Leads and
  frameworks, NOT authoritative citations; students verify and develop
  everything. Use when a student asks where to start researching, wants a
  research roadmap for an issue, or needs gaps identified in existing research.
argument-hint: "[legal issue]"
---

# /research-start

1. Load `~/.claude/plugins/config/claude-for-legal/legal-clinic/CLAUDE.md` → jurisdiction, practice area.
2. Use the workflow below.
3. Frame the issue specifically. Build the roadmap: statutory starting points (unverified), case law areas (not cases), regulatory sources (if applicable), secondary sources, search terms.
4. If the student has uploaded existing research, synthesize it and identify gaps.
5. Output with a prominent "leads not authorities" header. Everything is a starting point the student verifies.

```
/legal-clinic:research-start "habitability defense to nonpayment eviction in [State]"
```

---

# Research Start: Roadmap, Not Research

## Purpose

Legal research is essential to clinical education. But the initial phase — figuring out *what* to research, finding the right statute, understanding the framework — is often the most time-consuming and least educational part. Students spend hours finding the starting point before they can do the actual research.

This skill produces the starting point: statutes to check, case law areas to investigate, search terms for Westlaw and CourtListener. **None of it is verified. None of it is authoritative. All of it is a lead for the student to run down.**

**This is a pedagogical safeguard, not just an ethical one.** Students still learn to research. They just start from a better place.

## Load context

Read `~/.claude/plugins/config/claude-for-legal/legal-clinic/CLAUDE.md` → jurisdiction (state), practice areas.

## Workflow

### Step 0: Seed documents first

**Before building the roadmap, read the clinic's own seed documents.** The supervising attorney uploaded them at cold-start (handbook, filing guides, local court rules, intake forms, example case files, prior memos). They are pre-vetted and jurisdiction-specific, and they will beat any Westlaw query in the first 20 minutes of a student's research.

1. Read `~/.claude/plugins/config/claude-for-legal/legal-clinic/CLAUDE.md` → `## Seed documents`. Identify any item whose purpose or filename matches the research area (e.g., "Alameda UD filing guide" for an unlawful detainer (UD) habitability question; a redacted sample case file in the same practice area; a prior memo on the same issue).
2. For each match, surface it as a **Seed documents to read first** block at the top of the roadmap output. Name the file, say why it matters for this specific question, and say what it likely covers vs. where outside research will still be needed.
3. If no seed documents match the issue, say so plainly ("No clinic seed documents match this issue — proceeding straight to primary sources"). Don't fabricate a match.
4. If the clinic has the `LIMITED DATA` flag set in `## Seed documents`, add a one-line note: "Clinic has fewer than 10 seed docs; your professor's precedent bank is thin — lean harder on primary sources and flag what's missing for your supervisor."

The roadmap still covers statutes, case law areas, regulatory sources (if applicable), secondary sources, and search terms. Seed docs are the first lead, not a replacement for the rest, but surface them above everything else so the student starts where their supervisor's precedent starts.
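
The matching, no-match, and `LIMITED DATA` rules in this step can be sketched as a small function. This is a minimal sketch that takes the seed document entries and the flag as already read from `## Seed documents`. The names (`seed_block`, `words`), the sample entries, and the keyword-overlap test are hypothetical; keyword overlap is a crude stand-in for reading each document's purpose.

```python
import re

# The messages from steps 3 and 4.
NO_MATCH = (
    "No clinic seed documents match this issue \u2014 "
    "proceeding straight to primary sources"
)
LIMITED_NOTE = (
    "Clinic has fewer than 10 seed docs; your professor's precedent bank is "
    "thin \u2014 lean harder on primary sources and flag what's missing for "
    "your supervisor."
)


def words(text):
    """Return the lowercase alphabetic tokens in text."""
    return set(re.findall(r"[a-z]+", text.lower()))


def seed_block(entries, limited_data, issue_terms):
    """Hypothetical helper: lines for the 'Seed documents to read first' block."""
    # Keep only real overlaps; an empty result is reported, never padded.
    lines = [e for e in entries if words(e) & issue_terms] or [NO_MATCH]
    if limited_data:
        lines.append(LIMITED_NOTE)
    return lines


# Sample entries.
SAMPLE = [
    "Alameda UD filing guide: filing steps for UD cases",
    "Asylum intake form: first client interview",
]

for line in seed_block(SAMPLE, True, {"ud", "habitability", "eviction"}):
    print(line)
```

The fallback to `NO_MATCH` is the design point: when nothing overlaps, the block says so instead of offering the closest unrelated file.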

### Step 1: Frame the issue

What's the research question? Be specific. Not "eviction defenses" — "habitability defense to nonpayment eviction in [State], specifically whether a broken heater qualifies and whether the tenant had to give written notice."

If the question is too broad, narrow it with the student: "That's three research questions. Let's take them one at a time. Which first?"

### Step 2: Build the roadmap

**Statutory starting points:**
List statutes that are *likely* relevant. State explicitly that these are likely, not confirmed.

> **Likely relevant statutes** (UNVERIFIED — confirm currency and applicability):
> - [State] Landlord-Tenant Act, likely at [State Code Title X] — look for "warranty of habitability" or "repair and deduct"
> - Local housing code for [City/County] — may define specific conditions (heat, water) as required
> - `[VERIFY each citation is current and correct — codes get renumbered]`

**Case law areas to investigate:**
Not cases — *areas*. The student finds the cases.

> **Case law areas:**
> - [State] Supreme Court or appellate decisions on implied warranty of habitability — look for the leading case establishing the doctrine
> - Cases on what conditions qualify — heat specifically, if any
> - Cases on procedural prerequisites: did the tenant have to give notice? Withhold rent? Escrow it?
> - Cases on the remedy — offset against rent owed, or a separate damages claim?

**Regulatory / administrative sources:**
If applicable (immigration especially).

> **Administrative sources:**
> - [Agency] regulations at [CFR cite area]
> - Agency guidance or policy manuals — often more current than regs
> - For immigration: USCIS Policy Manual, BIA precedent decisions

**Secondary sources to orient:**
Where to get the framework before diving into primary sources.

> **Secondary sources (for framework, not to cite):**
> - [State] practice guide on landlord-tenant (check clinic library)
> - Relevant CLE materials
> - Law review notes on the specific issue if it's contested

**Search terms:**
For Westlaw, or whatever the clinic uses.

> **Search terms to try:**
> - Westlaw: `"warranty of habitability" /s heat! & [State]`
> - CourtListener: `implied warranty of habitability AND (heat OR heater) AND [State]`
> - Refine based on what comes back — these are starting queries
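
Both queries follow one pattern: a doctrine phrase, the condition at issue, and the jurisdiction. A minimal sketch of that pattern follows. The function names, the `proximity` parameter, and the sample state are hypothetical, and quoting the doctrine phrase and any multi-word state name is an assumption of this sketch. Confirm connector syntax against each platform's own help pages.

```python
def quote_if_multiword(term):
    """Wrap a multi-word term in quotes so it is searched as a phrase."""
    return f'"{term}"' if " " in term else term


def westlaw_query(phrase, stem, state, proximity="/s"):
    """Hypothetical helper for a Terms and Connectors query."""
    # /s = same sentence, /p = same paragraph, ! = root expander, & = AND
    return f'"{phrase}" {proximity} {stem}! & {quote_if_multiword(state)}'


def courtlistener_query(phrase, variants, state):
    """Hypothetical helper: boolean query with the variants spelled out."""
    alternatives = " OR ".join(variants)
    return f'"{phrase}" AND ({alternatives}) AND {quote_if_multiword(state)}'


# "New York" is only a sample value for [State].
narrow = westlaw_query("warranty of habitability", "heat", "New York")
broad = westlaw_query("warranty of habitability", "heat", "New York", "/p")
free = courtlistener_query(
    "implied warranty of habitability", ["heat", "heater"], "New York"
)
print(narrow, broad, free, sep="\n")
```

Loosening `/s` to `/p` is one way to refine when the first query returns too little.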

### Step 3: Flag what's uncertain

If the skill is unsure whether a source is relevant or current:

> `[UNCERTAIN: whether [State] has a specific statute on this vs. common-law
> doctrine only — the search will tell you]`

Uncertainty is stated, not hidden.

> **No silent supplement.** This skill produces leads, not authoritative citations — by design, students run the citations down themselves. But if a query to a configured research tool (Westlaw, CourtListener) returns few or no results for a specific rule or case, say so and stop. Do NOT manufacture citations from web search or model knowledge to fill a thin result set without asking. Say: "The search returned [N] results from [tool]. Coverage appears thin for [rule]. Options: (1) broaden the search query, (2) try a different research tool, (3) search the web — results will be tagged `[web search — verify]` and should be checked against a primary source before relying, or (4) stop here and flag the gap for your supervisor. Which would you like?" The supervising attorney decides whether to accept lower-confidence sources.
>
> **Source attribution.** Tag every suggested citation with where it came from: `[Westlaw]`, `[CourtListener]`, or the MCP tool name for citations retrieved from a legal research connector; `[web search — verify]` for web-search citations; `[model knowledge — verify]` for citations recalled from training data; `[user provided]` for citations supplied by the supervising attorney or case file. Citations tagged `verify` carry higher fabrication risk and should be checked first. Never strip or collapse the tags — they tell the student which leads are raw research and which are model guesses to verify against a primary source.
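
The two rules above (stop on thin results, tag every citation) can be sketched together. The tag strings and the stop-and-ask message come from this step. Everything else is hypothetical: the `Lead` class, the source keys, and the function names.

```python
from dataclasses import dataclass

# Tag strings from this step; the dictionary keys are hypothetical.
TAGS = {
    "westlaw": "[Westlaw]",
    "courtlistener": "[CourtListener]",
    "web": "[web search \u2014 verify]",
    "model": "[model knowledge \u2014 verify]",
    "user": "[user provided]",
}


@dataclass(frozen=True)
class Lead:
    citation: str
    source: str  # a TAGS key, or the name of an MCP research tool

    @property
    def tag(self):
        # A source not in TAGS is treated as an MCP tool and tagged by name.
        return TAGS.get(self.source, f"[{self.source}]")

    def render(self):
        # The tag always travels with the citation.
        return f"{self.citation} {self.tag}"


def review_order(leads):
    """Put leads tagged 'verify' first; the sort is stable otherwise."""
    return sorted(leads, key=lambda lead: "verify" not in lead.tag)


def thin_result_prompt(results, tool, rule):
    """Return the stop-and-ask message for a search with few or no results."""
    return (
        f"The search returned {len(results)} results from {tool}. "
        f"Coverage appears thin for {rule}. Options: (1) broaden the search "
        "query, (2) try a different research tool, (3) search the web \u2014 "
        f"results will be tagged {TAGS['web']} and should be checked against "
        "a primary source before relying, or (4) stop here and flag the gap "
        "for your supervisor. Which would you like?"
    )


# Placeholders, not real citations.
leads = [Lead("[case A]", "westlaw"), Lead("[case B]", "model")]
for lead in review_order(leads):
    print(lead.render())
```

`thin_result_prompt` returns a question and never adds to `results`, so filling a gap from a lower-confidence source always takes an explicit choice.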

### Step 4: Synthesize uploaded research (if any)

If the student uploads research they have already done, read it and identify what's covered and what's missing.

> **From your research so far:**
> - You have: [summary of what's covered]
> - Gap: [what the roadmap above suggests that you haven't found yet]
> - `[VERIFY: the case you cited — [name] — run through a citator (verify it is good law) it, it may have been distinguished or limited]`
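
The comparison amounts to checking the roadmap's topics against what the student found. A minimal sketch, assuming the uploaded research has already been sorted by topic into a dictionary (the part that takes actual reading). The `synthesize` name, the short topic labels, and the placeholder case names are hypothetical.

```python
def synthesize(roadmap_topics, student_research):
    """Hypothetical helper: split topics into covered and missing, flag cites."""
    covered = [t for t in roadmap_topics if student_research.get(t)]
    gaps = [t for t in roadmap_topics if not student_research.get(t)]
    # Every cited case gets a citator flag, even under a covered topic.
    flags = [
        f"[VERIFY: run {case} through a citator]"
        for cases in student_research.values()
        for case in cases
    ]
    return covered, gaps, flags


# Hypothetical labels for the four case law areas in Step 2.
topics = ["leading case", "qualifying conditions", "prerequisites", "remedy"]
# Placeholder names, not real cases. An empty list counts as a gap.
research = {"leading case": ["[case A]"], "remedy": []}

covered, gaps, flags = synthesize(topics, research)
print("You have:", covered)
print("Gap:", gaps)
print(*flags, sep="\n")
```

"Covered" here means only that the student found something on the topic, which is why each cited case is still flagged.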

## Output

```markdown
═══════════════════════════════════════════════════════════════════════
  RESEARCH ROADMAP — LEADS, NOT AUTHORITIES
  Nothing below is a verified citation. Every statute, every case area,
  every search term is a starting point for YOUR research. You verify
  currency, applicability, and accuracy. You find the actual cases.
  If something below turns out to be wrong or outdated, that's expected —
  this is a map of where to look, not a substitute for looking.
═══════════════════════════════════════════════════════════════════════

# Research Roadmap: [Issue]

**Jurisdiction:** [State] | **Practice area:** [area]

## Seed documents to read first

[Per Step 0. List any clinic seed docs that match the issue with a one-line
"what this likely covers" note. If none matched: "No clinic seed documents
match this issue — proceeding to primary sources."]

## Statutory starting points (UNVERIFIED)

[list with VERIFY flags]

## Case law areas to investigate

[areas, not cases]

## Administrative / regulatory sources

[if applicable]

## Secondary sources (for framework, not citation)

[list]

## Search terms

**Westlaw:** [queries]

## Uncertainty flags

[Everywhere the roadmap is genuinely unsure]

---

## What to do with this

1. Start with a secondary source to get the framework
2. Find and read the primary statutes — confirm the citations above are current
3. Run the searches, find the leading cases
4. Run everything through a citator (verify it is good law) before relying on it
5. Come back and run `/memo` to scaffold your analysis once you have the rule

## What this roadmap does NOT do

- **It does not give you citations you can use.** Every cite above is a lead
  to verify, not an authority to rely on.
- **It does not do the research.** You do the research. This gets you to the
  starting line faster.
- **It does not replace Westlaw.** Those have the actual cases. This
  tells you where to point them.

---

**Cite verification — required before use.** Citations above were generated by an AI model and have not been verified. Before relying on any case, statute, or rule — or including it in client work — run it through Westlaw, CourtListener, or your clinic's research platform for accuracy and current good-law status. Flag unverified citations to your supervisor.
```
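
One way to confirm a draft kept the template's safeguards is a simple order check. This is a sketch under stated assumptions: the marker strings are copied from the template above, `check_roadmap` is a hypothetical name, and the administrative section is left out of the required list on the assumption that "if applicable" makes it optional.

```python
# Markers copied from the template, in the order they should appear.
# Assumption: the administrative / regulatory section is optional.
REQUIRED = [
    "LEADS, NOT AUTHORITIES",
    "## Seed documents to read first",
    "## Statutory starting points (UNVERIFIED)",
    "## Case law areas to investigate",
    "## Secondary sources (for framework, not citation)",
    "## Search terms",
    "## Uncertainty flags",
    "## What to do with this",
    "## What this roadmap does NOT do",
    "Cite verification",
]


def check_roadmap(text):
    """Hypothetical helper: markers not found after the previous match."""
    problems = []
    cursor = 0
    for marker in REQUIRED:
        # Searching from the cursor enforces order as well as presence.
        position = text.find(marker, cursor)
        if position == -1:
            problems.append(marker)
        else:
            cursor = position + len(marker)
    return problems


# A draft that dropped the banner.
draft = "\n".join(REQUIRED[1:])
print(check_roadmap(draft))
```

This checks structure only. It says nothing about whether any lead in the roadmap is accurate.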

## What this skill does NOT do

- **Provide authoritative citations.** Explicitly, by design. The student verifies every cite before using it.
- **Replace legal research.** It accelerates the "where do I start" phase; the research itself is still the student's.
- **Guarantee the roadmap is complete.** It's a starting set of leads. The research may reveal sources the roadmap missed — that's fine, that's research.

## Close with the next-steps decision tree

End with the next-steps decision tree per CLAUDE.md `## Outputs`. Customize the options to what this skill just produced — the five default branches (draft the X, escalate, get more facts, watch and wait, something else) are a starting point, not a lock-in. The tree is the output; the lawyer picks.

