---
name: semester-handoff
description: >
  End-of-semester case handoff memos — the mirror of /ramp. Produces per-case
  transition memos and a cohort summary so the departing cohort hands work to
  the incoming cohort cleanly. Reads deadlines, client-comms, and case history.
  Use when the professor or departing students need to wrap up the semester,
  build transition memos, or offboard a graduating/withdrawing student.
argument-hint: "[--semester=YYYY-term (default: current)] [--case=[case_id] (for a single case)]"
---

# /semester-handoff

1. Load `~/.claude/plugins/config/claude-for-legal/legal-clinic/CLAUDE.md` → clinic profile, semester dates, supervision style.
2. Load `~/.claude/plugins/config/claude-for-legal/legal-clinic/deadlines.yaml` and `~/.claude/plugins/config/claude-for-legal/legal-clinic/client-comms/[case-id]/log.md` per case.
3. Use the workflow below.
4. Take the active-case list as input (ask for one if the clinic has no central list). Map outgoing → incoming owners.
5. Generate per-case handoff memo → `~/.claude/plugins/config/claude-for-legal/legal-clinic/handoffs/[semester]/[case_id].md`.
6. Generate cohort summary → `~/.claude/plugins/config/claude-for-legal/legal-clinic/handoffs/[semester]/_summary.md`.
7. Route per supervision model — formal queue / configurable flags / lighter-touch.
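
The arguments and output locations in these steps can be sketched as follows. The `--semester` and `--case` options and the `handoffs/[semester]/` layout come from this file. The function names and the sample IDs are hypothetical.

```python
import argparse
from pathlib import Path

# Config root used throughout this skill ("~" left unexpanded for readability).
ROOT = Path("~/.claude/plugins/config/claude-for-legal/legal-clinic")


def parse_args(argv, current_semester):
    """Hypothetical parser mirroring the argument hint."""
    parser = argparse.ArgumentParser(prog="semester-handoff")
    parser.add_argument("--semester", default=current_semester)
    parser.add_argument("--case", default=None)
    return parser.parse_args(argv)


def output_paths(semester, case_ids):
    """Hypothetical helper: list the files a full-cohort run would write."""
    handoff_dir = ROOT / "handoffs" / semester
    memos = [handoff_dir / f"{case_id}.md" for case_id in case_ids]
    return memos + [handoff_dir / "_summary.md"]


# Hypothetical semester label and case IDs.
args = parse_args([], current_semester="2026-spring")
paths = output_paths(args.semester, ["case-001", "case-002"])
print([p.name for p in paths])  # ['case-001.md', 'case-002.md', '_summary.md']
```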

---

# Semester Handoff

## Purpose

Every semester, clinics lose their entire workforce and rebuild. `/ramp` solves half the problem — it onboards the new cohort. This skill solves the other half: it offboards the departing cohort by producing handoff memos that capture what the next student needs to know about every active case.

Without handoff memos, case knowledge walks out the door with the departing student. The new student starts from the case file and intake summary, which are never enough, and wastes two weeks re-learning the case before doing anything useful. The client experiences the re-learning as a regression: calls go unanswered while the new student catches up, and questions already answered get asked again.

## Audience

The professor or departing students. The professor runs the skill to orchestrate the full cohort offboarding; individual students can run it on their own cases if they're leaving mid-semester (graduation, withdrawal).

## Load context

- `~/.claude/plugins/config/claude-for-legal/legal-clinic/CLAUDE.md` → clinic profile, semester, practice areas, supervision style
- `~/.claude/plugins/config/claude-for-legal/legal-clinic/deadlines.yaml` → all active deadlines, grouped by case
- `~/.claude/plugins/config/claude-for-legal/legal-clinic/client-comms/[case-id]/log.md` (per case) → communications history
- Case files / intake summaries the clinic maintains
- Student roster — who owns what going into the handoff
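
One way to catch gaps before drafting is to check that the fixed-path inputs exist. This is a minimal sketch: the file names come from the list above, while `missing_inputs` and the sample case IDs are hypothetical. Case files and the roster have no fixed path here, so the check leaves them out.

```python
import tempfile
from pathlib import Path


def missing_inputs(root, case_ids):
    """Hypothetical helper: return expected input files that are absent."""
    expected = [root / "CLAUDE.md", root / "deadlines.yaml"]
    expected += [root / "client-comms" / c / "log.md" for c in case_ids]
    return [p.relative_to(root).as_posix() for p in expected if not p.is_file()]


# Demo against a throwaway directory standing in for the config root.
with tempfile.TemporaryDirectory() as tmp:
    root = Path(tmp)
    (root / "CLAUDE.md").write_text("# clinic profile\n")
    log = root / "client-comms" / "case-001" / "log.md"
    log.parent.mkdir(parents=True)
    log.write_text("")
    gaps = missing_inputs(root, ["case-001", "case-002"])  # hypothetical IDs

print(gaps)  # ['deadlines.yaml', 'client-comms/case-002/log.md']
```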

## Workflow

### Step 1: Identify cases and owners

- Pull all active cases from intake records, the `case_id` values in `~/.claude/plugins/config/claude-for-legal/legal-clinic/deadlines.yaml`, and the `client-comms` folders
- For each case: which student currently owns it, and are they staying or leaving?
- Map: outgoing owner → incoming owner (if known; otherwise mark "TBD — professor to assign")

If the clinic doesn't maintain a central active-case list, the skill needs one input: a list of active cases. Ask for it. Don't guess.
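
This step can be sketched as below. The function, its parameters, and the sample data are hypothetical.

```python
def map_transitions(active, owners, assignments):
    """Hypothetical helper: return (case, outgoing, incoming) rows."""
    if active is None:
        # No central list: stop and ask instead of guessing.
        raise ValueError("Active-case list required; ask the clinic for it.")

    rows = []
    for case_id in sorted(active):
        outgoing = owners[case_id]
        fallback = "TBD — professor to assign"
        rows.append((case_id, outgoing, assignments.get(case_id, fallback)))

    return rows


# Hypothetical data.
rows = map_transitions(
    active=["case-001", "case-002", "case-003"],
    owners={"case-001": "student-a", "case-002": "student-b", "case-003": "student-c"},
    assignments={"case-001": "student-x"},  # made by the professor
)
print(rows[1])   # ('case-002', 'student-b', 'TBD — professor to assign')
```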

### Step 2: Per-case handoff memo

For each case:

```markdown
# Case Handoff — [case name] — [semester ending]

**Case ID:** [case_id]
**Practice area:** [area]
**Outgoing student:** [name]
**Incoming student:** [name or "TBD"]
**Supervising attorney:** [professor]
**Client:** [name or client ID]

---

## Where we are

[One paragraph: current posture. What's been done, what's pending, where the case is heading. If the case is at a natural pause point or between filings, say so.]

## Pending deadlines

*Pulled from `~/.claude/plugins/config/claude-for-legal/legal-clinic/deadlines.yaml`. Incoming student's first job is to confirm these are accurate and owned.*

| Due | Type | Description | Notes |
|---|---|---|---|
| [date] | [type] | [one-line] | [if tight: "URGENT — due within [N] days of semester start"] |

## What's been done

- [Key actions this semester: intake, filings, hearings, major correspondence]
- [Documents produced — with pointers to where they live]

## What's open

- [Decisions pending: e.g., "client hasn't decided whether to accept settlement offer"]
- [Research gaps: e.g., "need to confirm whether [jurisdiction] allows [remedy]"]
- [Open communications: e.g., "awaiting response from opposing counsel's office"]

## Client relationship

- [How often has the student been in touch? Phone, email, in-person?]
- [Any relationship context the next student should know: language preference, trust-building notes, circumstances that affect scheduling]
- [Upcoming planned contact or appointments]

## Documents drafted / filed

*Pointers, not content.*

- [Date] [Document type] — [path or file reference] — [status: filed / drafted / in review queue]

## Communications history summary

*From `~/.claude/plugins/config/claude-for-legal/legal-clinic/client-comms/[case-id]/log.md`. Three-line summary here; incoming student reads the full log.*

[Short summary of recent contact patterns — e.g., "3 phone calls since intake, all in Spanish, client prefers evenings. Last contact: 2026-04-15, confirmed address for hearing notice."]

## Professor's flags for incoming student

*Added by professor review before the handoff memo goes to the incoming student. Could include: "this case has a sensitive family dynamic — read the intake carefully before calling client"; "client has requested all mail go to PO box not home address"; "there's a scope question here we haven't resolved — check with me in week 1."*

[flags, or "none"]

## First-week priorities for incoming student

1. [Specific — e.g., "Call [client] within 48 hours of taking the case. Introduce yourself. Confirm you've received the case file."]
2. [Deadline-driven — e.g., "Answer to eviction complaint is due [date]. Review outgoing student's draft, revise, file."]
3. [Knowledge-gap — e.g., "Read outgoing student's memo on the habitability defense before the 4/28 status conference."]

---

**Handoff prepared by:** [outgoing student]
**Date:** [YYYY-MM-DD]
**Reviewed by:** [supervising attorney, if applicable per supervision model]
```
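
The "Pending deadlines" table is the most mechanical part of the memo, so here is a minimal sketch of filling it. The columns and the URGENT wording come from the template. The record fields (`case_id`, `due`, `type`, `description`) are named after the template's case ID and table columns, and the 14-day value for `[N]` is a sample value.

```python
from datetime import date

TIGHT_DAYS = 14  # Sample value for [N].


def deadline_table(deadlines, case_id, semester_start):
    """Hypothetical helper: render one case's deadlines as a Markdown table."""
    lines = ["| Due | Type | Description | Notes |", "|---|---|---|---|"]
    own = [d for d in deadlines if d["case_id"] == case_id]
    for d in sorted(own, key=lambda item: item["due"]):
        days = (d["due"] - semester_start).days
        if days <= TIGHT_DAYS:
            note = f"URGENT \u2014 due within {TIGHT_DAYS} days of semester start"
        else:
            note = ""
        # Escape pipes so free text cannot split a table cell.
        description = d["description"].replace("|", "\\|")
        lines.append(f"| {d['due'].isoformat()} | {d['type']} | {description} | {note} |")
    return "\n".join(lines)


# Hypothetical records, as if already parsed from deadlines.yaml.
sample = [
    {"case_id": "case-001", "due": date(2026, 10, 15), "type": "hearing",
     "description": "Status conference"},
    {"case_id": "case-001", "due": date(2026, 9, 1), "type": "filing",
     "description": "Answer to complaint"},
    {"case_id": "case-002", "due": date(2026, 8, 10), "type": "filing",
     "description": "Reply brief"},
]
table = deadline_table(sample, "case-001", semester_start=date(2026, 8, 24))
print(table)
```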

### Step 3: Cohort summary

After all per-case memos, produce `~/.claude/plugins/config/claude-for-legal/legal-clinic/handoffs/[semester]/_summary.md`:

```markdown
# Cohort Handoff Summary — [semester ending]

**Departing students:** [N]
**Incoming students:** [N]
**Active cases transitioning:** [N]
**Cases closing at semester end (no transition):** [N]

---

## Transitions

| Case | Outgoing | Incoming | Practice area | Urgency |
|---|---|---|---|---|
| [case_id] | [name] | [name or TBD] | [area] | [standard / deadline within 2 weeks / urgent] |

## Unassigned

[cases whose incoming student is "TBD" — professor assigns before next semester]

## Deadlines within 30 days of semester start

[pulled from deadlines.yaml — these are the cases the new cohort hits running]

## Notes for professor

- [Any case that raised concern about student performance, flagged for closer supervision]
- [Any case where the outgoing student is willing to stay on consult — e.g., graduating 3L who wants to mentor the 2L taking over]
- [Patterns across handoffs — e.g., "three of six cases have active deadlines in first 14 days; consider front-loading ramp exercises on those practice areas"]
```
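
The Unassigned section and the 30-day list can be derived from the same per-case data. In this sketch, the 30-day window comes from the template. All names and sample data are hypothetical.

```python
from datetime import date


def summarize(cases, start):
    """Hypothetical helper: build the derived parts of _summary.md."""
    unassigned = [c["id"] for c in cases if c["incoming"] == "TBD"]
    # Everything due up to 30 days after start, earliest first.
    near = sorted(
        (due, c["id"]) for c in cases for due in c["dues"] if (due - start).days <= 30
    )
    return unassigned, near


# Hypothetical data.
cases = [
    {"id": "case-001", "incoming": "student-x", "dues": [date(2026, 9, 1)]},
    {"id": "case-002", "incoming": "TBD", "dues": [date(2026, 8, 10)]},
    {"id": "case-003", "incoming": "student-y",
     "dues": [date(2026, 9, 20), date(2026, 11, 2)]},
]
unassigned, near = summarize(cases, start=date(2026, 8, 24))
print(unassigned)                   # ['case-002']
print([case for _, case in near])   # ['case-002', 'case-001', 'case-003']
```

A case that is both on the 30-day list and unassigned, like `case-002` here, is likely worth raising first under "Notes for professor".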

### Step 4: Professor review (if supervision model calls for it)

Closing a case or transitioning it to a new student is a consequential action, so it is gated. The gate is the supervision workflow under `## Supervision style` in `~/.claude/plugins/config/claude-for-legal/legal-clinic/CLAUDE.md`, reinforced by the Part 0 role check, which confirms that a licensed supervising attorney owns the setup. Regardless of supervision style, case-closing memos always get professor sign-off before the case is marked closed in the handoff document.

Per `~/.claude/plugins/config/claude-for-legal/legal-clinic/CLAUDE.md` supervision style:

- **Formal review queue:** every handoff memo goes into the review queue before release to the incoming student. Professor approves, edits, or returns.
- **Configurable flags:** memos carry "CHECK WITH [PROFESSOR] BEFORE RELYING". The professor reviews informally, and the student is responsible for checking in.
- **Lighter-touch:** memos carry the standard AI-assisted label, and the professor reviews through the clinic's existing structure. Case-closing memos still route to the professor before closure.
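
These rules can be read as a small decision table. The three styles, the flag wording, and the override for case-closing memos come from the text above, and the style keys are the `Model` values in `CLAUDE.md`. The `Route` type and the exact AI-assisted label text are placeholders for illustration.

```python
from dataclasses import dataclass
from typing import Optional


@dataclass(frozen=True)
class Route:
    """Hypothetical routing result for one memo."""
    needs_signoff: bool   # True: hold the memo until the professor approves.
    label: Optional[str]  # Text stamped on the memo, if any.


def route_memo(style, professor, closing):
    """Hypothetical helper; the style keys are the Model values in CLAUDE.md."""
    if style == "formal review queue":
        needs_signoff, label = True, None
    elif style == "configurable flags, informal review":
        needs_signoff = False
        label = f"CHECK WITH {professor.upper()} BEFORE RELYING"
    elif style == "lighter-touch":
        needs_signoff, label = False, "AI-assisted"  # Placeholder label text.
    else:
        raise ValueError(f"unknown supervision style: {style}")
    # Case-closing memos need sign-off under every style.
    return Route(needs_signoff or closing, label)


print(route_memo("lighter-touch", "Professor", closing=False).needs_signoff)  # False
print(route_memo("lighter-touch", "Professor", closing=True).needs_signoff)   # True
```

Applying the closing rule after the style branches means no style setting can switch it off.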

### Step 5: Hand off

Once reviewed, handoff memos live at `~/.claude/plugins/config/claude-for-legal/legal-clinic/handoffs/[semester]/[case_id].md`. The incoming student reads them during their `/ramp` run at the start of the next semester, when `/ramp` should surface the memos for the cases assigned to that student.

## Integration

- **`/ramp`:** at the start of next semester, reads `~/.claude/plugins/config/claude-for-legal/legal-clinic/handoffs/[most-recent-semester]/` and surfaces per-case memos for the cases each new student is taking on.
- **`/deadlines`:** feeds the pending-deadlines section of each memo.
- **`/client-comms-log`:** feeds the communications history summary.
- **`/supervisor-review-queue` (if formal review enabled):** handoff memos route here for professor approval.
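
The `/ramp` lookup depends on resolving `[most-recent-semester]` correctly. The sketch below uses the `[year]-[spring|summer|fall]` folder convention from `handoffs/_README.md`. The helper names and sample data are hypothetical, and this is not a description of how `/ramp` is actually implemented.

```python
import tempfile
from pathlib import Path

# Term names from handoffs/_README.md, in calendar order.
TERM_ORDER = {"spring": 0, "summer": 1, "fall": 2}


def semester_key(name):
    """Turn 'YYYY-term' into a chronologically sortable tuple."""
    year, term = name.split("-", 1)
    return int(year), TERM_ORDER[term]


def memos_for(handoffs, assigned):
    """Hypothetical helper: existing memos for a student's assigned cases."""
    folders = [p for p in handoffs.iterdir() if p.is_dir()]
    latest = max(folders, key=lambda p: semester_key(p.name))
    candidates = [latest / f"{case_id}.md" for case_id in assigned]
    return [p for p in candidates if p.is_file()]


# Demo against a throwaway directory standing in for handoffs/.
with tempfile.TemporaryDirectory() as tmp:
    handoffs = Path(tmp)
    for semester in ("2026-spring", "2026-fall"):
        (handoffs / semester).mkdir()
        (handoffs / semester / "case-001.md").write_text("memo\n")
    found = [
        p.relative_to(handoffs).as_posix()
        for p in memos_for(handoffs, ["case-001", "case-002"])
    ]

print(found)  # ['2026-fall/case-001.md']
```

The explicit term order avoids a subtle bug: a plain alphabetical sort places `2026-fall` before `2026-spring` and would select the older folder.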

## What this skill does not do

- **Close cases.** Handoff is for cases transitioning to the next cohort. Cases closing at semester end should get a final internal status memo (`/legal-clinic:status internal`) for the file and be marked closed in the handoff document; the status skill supports `client | internal | court` audiences.
- **Assign incoming students.** The professor assigns cases. The skill records the assignment; it doesn't choose.
- **Generate handoffs from scratch without clinic data.** The skill needs the active-case list as input. If the clinic doesn't maintain one, the skill surfaces that gap as a blocker rather than inventing a list.
- **Replace a conversation.** The written memo is the record. The outgoing student should also have a conversation with the incoming student where feasible — the memo captures facts; a conversation captures judgment and relationship context the memo can't.
