---
name: status
description: >
  Case status summary by audience — client-facing (plain language), internal
  (for the professor), or court-ready (formal caption format per local rules).
  Same facts, different framing and depth. Use when a student needs to update
  the client, brief the professor, or prepare a court status report.
argument-hint: "[client | internal | court]"
---

# /status

1. Load `~/.claude/plugins/config/claude-for-legal/legal-clinic/CLAUDE.md` → supervision style, plain-language standards, jurisdiction.
2. Read the case notes, then follow the workflow below.
3. Generate the summary for the specified audience:
   - `client`: plain language covering what happened, what's next, what the client needs to do, and how to reach the clinic
   - `internal`: procedural posture, work done since the last check-in, upcoming dates, items needing professor input, student's assessment
   - `court`: formal status report in caption format per local rules
4. Route the draft for supervision by audience (client-facing and court-ready drafts are usually flagged).

```
/legal-clinic:status client
```

```
/legal-clinic:status internal
```

```
/legal-clinic:status court
```
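
The audience argument decides which sections get drafted. A minimal sketch of that dispatch, using the section names from this skill's templates: `SECTIONS` and `sections_for` are hypothetical names.

```python
# Hypothetical mapping: section names mirror the templates in this skill.
SECTIONS = {
    "client": [
        "What's happened",
        "What's next",
        "What you need to do",
        "How to reach us",
    ],
    "internal": [
        "Procedural posture",
        "Since last check-in",
        "Upcoming",
        "Needs professor input",
        "Student's assessment",
    ],
    "court": [
        "Procedural history",
        "Current status",
        "Outstanding matters",
        "Proposed next steps",
    ],
}


def sections_for(argument: str) -> list[str]:
    """Return the sections to draft for one audience (hypothetical helper)."""
    audience = argument.strip().lower()
    return SECTIONS[audience]
```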

---

# Status: Audience-Aware Case Summaries

## Purpose

Clinics generate enormous numbers of status updates — to clients, to professors, to co-counsel, to courts. Same case, same facts, completely different documents. This skill takes the case notes and produces the right summary for the right reader.

## Load context

- `~/.claude/plugins/config/claude-for-legal/legal-clinic/CLAUDE.md` → supervision style, plain-language standards (for client-facing), jurisdiction.
- Case notes → facts.

## Audience modes

### Client-facing

**Reader:** The client. Probably stressed. Possibly unfamiliar with the legal process. Write to the reading level set by the plain-language standards in `~/.claude/plugins/config/claude-for-legal/legal-clinic/CLAUDE.md` (default: 6th grade).
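
One rough way to spot-check a draft against that reading level is a readability score. A minimal sketch, assuming the Flesch-Kincaid grade formula is an acceptable proxy (the plugin config may name a different standard): `count_syllables` and `fk_grade` are hypothetical helpers, and the syllable count is a vowel-group heuristic, not a dictionary lookup.

```python
import re


def count_syllables(word: str) -> int:
    """Estimate syllables by counting vowel groups (heuristic, hypothetical helper)."""
    word = word.lower()
    count = len(re.findall(r"[aeiouy]+", word))
    # Drop a likely silent final "e", but keep it for "-le" endings like "table".
    if word.endswith("e") and not word.endswith("le") and count > 1:
        count -= 1
    return max(count, 1)


def fk_grade(text: str) -> float:
    """Flesch-Kincaid grade level (assumed proxy for the clinic's standard)."""
    words = re.findall(r"[A-Za-z']+", text)
    if not words:
        return 0.0
    sentences = [s for s in re.split(r"[.!?]+", text) if s.strip()]
    syllables = sum(count_syllables(w) for w in words)
    return (
        0.39 * len(words) / len(sentences)
        + 11.8 * syllables / len(words)
        - 15.59
    )
```

Under this heuristic, "We filed your answer with the court." scores below grade 6 and "The responsive pleading was submitted." scores above it. The score is noisy on short text, so treat it as a prompt to reread, not a pass/fail gate.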

**Include:**
- What's happened since they last heard from the clinic
- What's happening next and when
- What (if anything) they need to do
- How to reach the clinic

**Don't include:**
- Legal analysis (the client doesn't need the IRAC: issue, rule, application, conclusion)
- Weaknesses in their case (when to have that conversation is the professor's call, and a status update is not the place for it)
- Jargon
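
Of the three exclusions, jargon is the one a simple word list can help catch. A minimal sketch, assuming the clinic keeps its own list: the `JARGON` entries and `find_jargon` are hypothetical, and the suggested wording is only a starting point for the student's rewrite.

```python
import re

# Hypothetical word list: term -> plainer wording to consider.
JARGON = {
    "responsive pleading": "answer",
    "continuance": "new, later date",
    "pro se": "without a lawyer",
}


def find_jargon(draft: str) -> list[tuple[str, str]]:
    """Return (term, suggestion) for each listed term found in the draft."""
    # Collapse whitespace so a phrase wrapped across lines still matches.
    text = " ".join(draft.split())
    return [
        (term, plain)
        for term, plain in JARGON.items()
        if re.search(rf"\b{re.escape(term)}\b", text, re.IGNORECASE)
    ]
```

The sketch reports matches instead of substituting them, since a blind swap can change the legal meaning of a sentence.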

*Review label for the student (not for the client — strip before sending):*
`[AI-ASSISTED DRAFT — requires student review and supervision step per plugin config]`

Check your jurisdiction's student practice rule for required law-student sign-off language; some jurisdictions require specific forms.

```markdown
Dear [Client],

I wanted to update you on your case.

**What's happened:** [Plain English. "We filed your answer with the court on
[date]" not "The responsive pleading was submitted."]

**What's next:** [What and when. "The court scheduled a hearing for [date] at
[time]. You need to be there." Or: "We're waiting for the landlord's lawyer
to respond. That could take a few weeks."]

**What you need to do:** [Specific and clear. Or: "Nothing right now — we'll
let you know when we need something from you."]

**How to reach us:** [Clinic phone, hours, student name]

[Student name]
Law Student, Certified Legal Intern
Under the supervision of [Supervising Attorney]
[Clinic name]
```

**Before sending:** sending a client status update is a consequential action. The gate is the supervision workflow under `## Supervision style` in `~/.claude/plugins/config/claude-for-legal/legal-clinic/CLAUDE.md`, reinforced by the Part 0 role check, which confirms that a licensed supervising attorney owns the setup. Confirm two things: that the draft has been reviewed per the supervision protocol (queue / flag / lighter-touch), and that all internal review labels (`[AI-ASSISTED DRAFT]`, `[VERIFY]`, etc.) have been removed from the client-facing copy.
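
The two pre-send conditions can be sketched as a single check. This assumes only the two label prefixes named above (a real config may define more); `leftover_labels`, `ready_to_send`, and the `reviewed` flag are hypothetical.

```python
import re

# Assumption: only these two prefixes; extend the pattern for other labels.
# [^\]]* also matches newlines, so labels wrapped across lines are caught.
REVIEW_LABEL = re.compile(r"\[(?:AI-ASSISTED DRAFT|VERIFY)[^\]]*\]")


def leftover_labels(draft: str) -> list[str]:
    """Return any internal review labels still present in the draft."""
    return REVIEW_LABEL.findall(draft)


def ready_to_send(draft: str, reviewed: bool) -> bool:
    """True only if review happened AND no internal labels remain."""
    # `reviewed` is hypothetical: set by a person after the supervision step.
    return reviewed and not leftover_labels(draft)
```

The sketch detects labels rather than deleting them: a leftover `[VERIFY]` marks something nobody has checked yet, and stripping it silently would hide that.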

### Internal (for the professor)

**Reader:** The supervising professor. Knows the law. Wants to know where the case stands and what the student needs from them.

**Include:**
- Procedural status (what stage the case has reached)
- What's been done since the last check-in
- What's coming up (deadlines, hearings)
- Issues needing professor input
- Student's assessment (how it's going, concerns)

```markdown
# Status: [Client] — [Matter] — [date]

**Student:** [name] | **Procedural posture:** [pre-filing / answer filed /
discovery / motion pending / etc.]

## Since last check-in

- [What's been done]

## Upcoming

| Date | What | Action needed by |
|---|---|---|
| [date] | [deadline/hearing] | [date] |

## Needs professor input

- [Question or decision point — specific]

## Student's assessment

[How it's going. Strengths, concerns, strategic questions. This is where the
student's thinking shows.]

---
[AI-ASSISTED DRAFT — student should revise the assessment section especially;
that's your thinking, not a summary of notes]
```
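
The `## Upcoming` table is the most mechanical part of this template. A minimal sketch of building it from dates already pulled out of the case notes: `upcoming_table`, its tuple input, the ISO date format, and the `OVERDUE` marker are all assumptions for illustration.

```python
from datetime import date


def upcoming_table(items: list[tuple[date, str, date]], today: date) -> str:
    """Render hypothetical (event date, description, action-by date) rows."""
    rows = ["| Date | What | Action needed by |", "|---|---|---|"]
    for when, what, action_by in sorted(items):  # earliest event first
        # Assumption: mark missed action dates instead of dropping the row.
        marker = " (OVERDUE)" if action_by < today else ""
        cell = what.replace("|", "\\|")  # keep a literal pipe from splitting the cell
        rows.append(
            f"| {when.isoformat()} | {cell} | {action_by.isoformat()}{marker} |"
        )
    return "\n".join(rows)
```

The sketch formats dates but does not compute deadlines; those come from the case notes and the applicable rules.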

### Court-ready

**Reader:** A judge or clerk. Formal. Specific to what the court needs (often a status report ordered by the court, or a statement in advance of a status conference).

**Include:**
- Procedural history (briefly)
- Current status of discovery/motions/settlement
- What's outstanding
- Proposed next steps or scheduling

**Format:** Per local rules. Caption, signature block, certificate of service if filed.

```markdown
═══════════════════════════════════════════════════════════════════════
  AI-ASSISTED DRAFT — requires student analysis and attorney review
  Court filings ALWAYS require professor review before filing
═══════════════════════════════════════════════════════════════════════

[Caption per jurisdiction — VERIFY against current local rules]

STATUS REPORT

[Party] respectfully submits this status report pursuant to [the court's
order of [date] / local rule [X] / in advance of the status conference
scheduled for [date]].

1. Procedural history: [brief]

2. Current status: [discovery status / motion status / settlement status]

3. Outstanding matters: [what's pending]

4. Proposed next steps: [scheduling, if the court wants input]

[Signature block — student attorney under supervision of [Professor]]

[Certificate of service if filing]

---

[VERIFY: caption format, local status report requirements, service
requirements — per current [Court] rules]
```
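
Every bracketed span in the template is either a blank to fill or an item to verify, and some brackets nest. A minimal sketch that lists whatever is still open before the draft goes to the professor: `open_items` is a hypothetical helper, and treating every square bracket as an open item is an assumption.

```python
def open_items(draft: str) -> list[str]:
    """Return each outermost [bracketed] span left in the draft (hypothetical helper)."""
    items: list[str] = []
    depth = 0
    start = 0
    for i, ch in enumerate(draft):
        if ch == "[":
            if depth == 0:
                start = i  # opening of an outermost span
            depth += 1
        elif ch == "]" and depth > 0:
            depth -= 1
            if depth == 0:
                items.append(draft[start : i + 1])
    if depth > 0:
        items.append(draft[start:])  # unclosed bracket: report it too
    return items
```

Tracking depth keeps a nested placeholder such as `[the court's order of [date]]` in one piece. Bracketed alterations in quotations (e.g. `[t]he`) will also be listed, so the output is a review checklist, not proof that the draft is ready to file.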

## Supervision routing

Per `~/.claude/plugins/config/claude-for-legal/legal-clinic/CLAUDE.md`:
- Client-facing → usually a flag trigger (client communication)
- Internal → no flag (it's going to the professor anyway)
- Court-ready → always flagged if the formal queue is enabled (court filing)
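
The three routing rules can be sketched as a small decision function. The names `route`, `formal_queue_enabled`, and `client_comms_trigger`, along with the returned strings, are hypothetical; the actual triggers live in the plugin config. The two non-flag fallbacks are assumptions drawn from the review requirements stated elsewhere in this skill.

```python
def route(
    audience: str,
    formal_queue_enabled: bool,
    client_comms_trigger: bool = True,  # hypothetical: models "usually" a trigger
) -> str:
    """Return the supervision step for a draft (hypothetical sketch)."""
    if audience == "internal":
        return "no flag"  # the professor is already the reader
    if audience == "client":
        # Assumption: an unflagged client draft is still reviewed before sending.
        return "flag" if client_comms_trigger else "review per protocol"
    if audience == "court":
        # Assumption: without the queue, professor review still precedes filing.
        return "flag" if formal_queue_enabled else "professor review"
    raise ValueError(f"unknown audience: {audience!r}")
```

In this sketch only `internal` can come back with no review step, since it is the one draft that never leaves the clinic.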

## What this skill does NOT do

- **Decide what to tell the client.** This applies especially to bad news and case weaknesses: the student discusses those with the professor first, then with the client. Status updates are status, not strategic advice.
- **File anything with a court.** The skill drafts the document, the professor reviews it, and filing follows clinic procedure.
- **Replace the student's assessment in the internal status.** The "student's assessment" section is the student's thinking; the draft can scaffold it but can't write it.

## Close with the next-steps decision tree

End with the next-steps decision tree per `## Outputs` in CLAUDE.md. Customize the options to what this skill just produced: the five default branches (draft the X, escalate, get more facts, watch and wait, something else) are a starting point, not a fixed list. The tree is the output; the lawyer picks.

