---
name: supervisor-review-queue
description: >
  Professor's review queue: student output waits here for professor approval
  before going to clients or courts. Only active if "formal review queue"
  supervision style was chosen at setup; otherwise dormant. Use when the
  professor wants to see what's waiting for review, approve, edit-then-approve,
  or return an item.
argument-hint: "[--approve ID | --return ID 'note' | --edit ID]"
---

# /supervisor-review-queue

1. Check `~/.claude/plugins/config/claude-for-legal/legal-clinic/CLAUDE.md` → supervision style. If NOT "formal review queue": explain that the clinic is set up for [flags/lighter-touch] supervision, that no formal queue exists, and how to switch.
2. Otherwise, use the workflow below.
3. Default (no arguments): show what's waiting, grouped by urgency and by student.
4. Actions: approve / edit-then-approve / return with note. Every action is logged.

```
/legal-clinic:supervisor-review-queue
```

```
/legal-clinic:supervisor-review-queue --approve Q-003
```

```
/legal-clinic:supervisor-review-queue --return Q-004 "Check the service requirement — local rules changed"
```
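
The invocations above reduce to one default view and three mutually exclusive actions. A minimal sketch of that mapping, assuming the arguments arrive as a single raw string; the function name `parse_command` and the `"list"` action label are hypothetical, while the flags come from the `argument-hint`.

```python
import argparse
import shlex


def parse_command(raw: str) -> tuple:
    """Hypothetical helper: map the argument string to (action, item ID, note)."""
    parser = argparse.ArgumentParser(prog="supervisor-review-queue")
    # Only one action per invocation.
    group = parser.add_mutually_exclusive_group()
    group.add_argument("--approve", metavar="ID")
    group.add_argument("--edit", metavar="ID")
    # "return" is a Python keyword, so the value is stored under another name.
    group.add_argument("--return", dest="return_", nargs=2, metavar=("ID", "NOTE"))
    # shlex keeps a quoted note together as one argument.
    args = parser.parse_args(shlex.split(raw))

    if args.approve:
        return ("approve", args.approve, None)
    if args.edit:
        return ("edit", args.edit, None)
    if args.return_:
        item_id, note = args.return_
        return ("return", item_id, note)
    # Assumption: "list" labels the default what's-waiting view.
    return ("list", None, None)
```

Because `--return` takes two values, a return without a note fails at parse time instead of reaching the student with no explanation.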

---

# Supervisor Review Queue (Optional)

## Purpose

Some clinics want a formal gate: the student drafts, the professor reviews, and only then is the output released. Others find that too prescriptive and supervise through case rounds and one-on-ones rather than through a queue.

**This skill is only active if `~/.claude/plugins/config/claude-for-legal/legal-clinic/CLAUDE.md` → Supervision style is "formal review queue."** Otherwise it's dormant. The cold-start interview asks the professor which supervision model they want, and this is one of three options.

Whether a clinic should adopt a formal review workflow has no single right answer. It depends on student experience level, caseload, and how the professor already runs supervision. The professor decides at setup and can change the choice later.

## Load context

`~/.claude/plugins/config/claude-for-legal/legal-clinic/CLAUDE.md` → supervision style. If NOT "formal review queue": respond with "The clinic is set up for [flags/lighter-touch] supervision — there's no formal queue. [Professor] reviews through [the clinic's existing structure]. To switch to a formal queue, edit CLAUDE.md → Supervision style."

If formal queue IS enabled → read flag triggers and proceed.
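
The activation check can be sketched as follows. CLAUDE.md records the setting on a `**Model:**` line under the `## Supervision style` heading; both function names are hypothetical.

```python
import re
from typing import Optional

# The setting is the "**Model:**" line under the "## Supervision style" heading.
STYLE_LINE = re.compile(
    r"## Supervision style.*?\*\*Model:\*\*[ \t]*([^\n]+)", re.IGNORECASE | re.DOTALL
)


def supervision_style(claude_md: str) -> Optional[str]:
    """Hypothetical helper: return the configured style, or None if it is absent."""
    match = STYLE_LINE.search(claude_md)
    if match is None:
        return None
    # Drop surrounding spaces, quotes, bold markers, and periods before comparing.
    return match.group(1).strip(' "*.').lower()


def queue_enabled(claude_md: str) -> bool:
    """Active only on an exact match; any other value leaves the skill dormant."""
    return supervision_style(claude_md) == "formal review queue"
```

A missing or unreadable setting counts as "not enabled", which keeps the queue off unless the professor chose it.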

## The queue

The queue lives at `references/review-queue.yaml`. Each entry has this shape:

```yaml
- id: Q-001
  type: "draft"  # intake | draft | memo | status | client-letter
  client: "[name or ID]"
  student: "[name]"
  submitted: [timestamp]
  flags:
    - rule: "Court filing"
      detail: "Eviction answer — always queued"
  content_path: "[path to the document]"
  status: "pending"  # pending | approved | edited-approved | returned
```
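
A malformed entry could silently drop out of the pending view, so it may be worth checking entries on load. A minimal sketch, assuming the YAML has already been parsed into a dict. The field names and allowed values come from the schema; `validate_entry` is hypothetical.

```python
REQUIRED = ("id", "type", "client", "student", "submitted",
            "flags", "content_path", "status")
TYPES = {"intake", "draft", "memo", "status", "client-letter"}
STATUSES = {"pending", "approved", "edited-approved", "returned"}


def validate_entry(entry: dict) -> list:
    """Hypothetical helper: return a list of problems; empty means the entry is valid."""
    missing = [field for field in REQUIRED if field not in entry]
    if missing:
        # The checks below need these fields, so stop here.
        return [f"missing field: {field}" for field in missing]

    problems = []
    if entry["type"] not in TYPES:
        problems.append(f"unknown type: {entry['type']}")
    if entry["status"] not in STATUSES:
        problems.append(f"unknown status: {entry['status']}")
    for flag in entry["flags"]:
        if not {"rule", "detail"} <= flag.keys():
            problems.append("flag needs both rule and detail")
    return problems
```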

## Modes

### What's waiting

```markdown
## Review Queue — [date]

**Pending:** [N] | **Oldest:** [N] hours

### 🔴 Deadline-sensitive
| ID | Type | Client | Student | Why flagged | Waiting |
|---|---|---|---|---|---|

### Standard
[same table]

### By student
[Breakdown — spot patterns: who's queueing a lot, who might need a check-in]
```
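
One way to compute the counts this template needs. The sketch takes entries whose `submitted` timestamp has already been parsed into a `datetime`; `summarize` is hypothetical.

```python
from collections import Counter
from datetime import datetime


def summarize(queue: list, now: datetime) -> dict:
    """Hypothetical helper: gather the counts and groupings for the queue view."""
    def submitted(entry: dict) -> datetime:
        return entry["submitted"]

    # Only pending items are waiting.
    pending = sorted((e for e in queue if e["status"] == "pending"), key=submitted)
    oldest_hours = (
        int((now - submitted(pending[0])).total_seconds() // 3600) if pending else 0
    )
    return {
        "pending": len(pending),
        "oldest_hours": oldest_hours,
        "by_student": Counter(e["student"] for e in pending),
    }
```

Passing `now` in, rather than reading the clock inside the function, keeps the "Oldest" figure consistent with the date in the heading.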

### Review an item

Show the item's full content, why it was flagged, and any student notes.

### Approve / edit-then-approve / return

- **Approve:** Status → approved, student notified, action logged.
- **Edit then approve:** Status → edited-approved. The professor edits inline and the edited version is the approved one. The original is preserved in the log so the student sees the diff (teaching moment).
- **Return:** Status → returned, with a note. The student revises and resubmits.
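
The three actions form a small state machine over the `status` field. A minimal sketch; `apply_action` is hypothetical.

```python
from typing import Optional

# (current status, action) -> new status
TRANSITIONS = {
    ("pending", "approve"): "approved",
    ("pending", "edit"): "edited-approved",
    ("pending", "return"): "returned",
}


def apply_action(entry: dict, action: str, note: Optional[str] = None) -> dict:
    """Hypothetical helper: return an updated copy of the entry."""
    key = (entry["status"], action)
    if key not in TRANSITIONS:
        raise ValueError(f"cannot {action} an item that is {entry['status']}")
    if action == "return" and not note:
        raise ValueError("a return needs a note")
    updated = {**entry, "status": TRANSITIONS[key]}
    return updated
```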

## Logging

Every action is logged. Approval logs are clinic records: they document that a licensed attorney, solicitor, barrister, or other authorised legal professional in the clinic's jurisdiction reviewed student work before it went to a client or court. That matters for the clinic's own compliance and for student evaluation.
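
The skill does not specify a log format. As one possibility, this sketch assumes an append-only JSON Lines file and shows a record that captures who reviewed what and when, keeping the student's original and a diff for edited approvals. The record fields and `log_action` are hypothetical.

```python
import difflib
import json
from datetime import datetime, timezone
from typing import Optional


def log_action(log_path: str, item_id: str, action: str, reviewer: str,
               original: Optional[str] = None, final: Optional[str] = None,
               note: Optional[str] = None) -> dict:
    """Hypothetical helper: append one review action to the log and return it."""
    record = {
        "time": datetime.now(timezone.utc).isoformat(),
        "id": item_id,
        "action": action,
        "reviewer": reviewer,
        "note": note,
    }
    if original is not None and final is not None:
        # Edit-then-approve: keep the original and the diff the student will see.
        record["original"] = original
        record["diff"] = "\n".join(difflib.unified_diff(
            original.splitlines(), final.splitlines(),
            fromfile="student", tofile="approved", lineterm="",
        ))
    # Assumption: JSON Lines format. Append mode leaves earlier records untouched.
    with open(log_path, "a", encoding="utf-8") as log:
        log.write(json.dumps(record) + "\n")
    return record
```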

## Teaching signal

The queue is also data. A pattern in one student's returns ("Student X keeps missing the service requirement") calls for a coaching conversation. A pattern in edits across students ("Everyone's demand letters are too long") calls for a `/ramp` update for next semester.
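
A rough sketch of how the two signals differ: coaching counts repeats per student, while a `/ramp` update counts distinct students per issue. It assumes each logged action carries a short `reason` tag and uses an arbitrary threshold of 2; the tag, the threshold, and `teaching_signals` are all hypothetical.

```python
from collections import Counter, defaultdict


def teaching_signals(log: list, threshold: int = 2) -> dict:
    """Hypothetical helper: split recurring issues into coaching and /ramp items."""
    returns = Counter()
    edited_students = defaultdict(set)
    for record in log:
        # `reason` is a hypothetical tag, e.g. "service requirement".
        if record["action"] == "return":
            returns[(record["student"], record["reason"])] += 1
        elif record["action"] == "edit":
            edited_students[record["reason"]].add(record["student"])
    return {
        # Same student returned repeatedly for the same reason.
        "coaching": sorted(key for key, n in returns.items() if n >= threshold),
        # Same edit needed across several different students.
        "ramp": sorted(reason for reason, students in edited_students.items()
                       if len(students) >= threshold),
    }
```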

## What this skill does NOT do

- **Run unless the professor chose it.** It's one of three supervision models, not the only one.
- **Auto-approve.** The professor approves.
- **Replace the clinic's existing supervision structure.** It's a gate for work product, not a substitute for case rounds, one-on-ones, or watching students in action.
